# Connectors

This plugin connects to the **LFA MCP Server**, which provides financial analytics tools from LSEG (London Stock Exchange Group). A single MCP server serves all tools, so no additional connectors are needed.

## How Commands Reference Tools

Commands in this plugin reference MCP tools by their exact tool name (e.g., `bond_price`, `interest_rate_curve`). The table in the next section groups the tools into categories and lists a placeholder for each category.

## Tool Categories

| Category | Placeholder | Tools | Description |
|----------|-------------|-------|-------------|
| Bond Pricing | `~~bond-pricing` | `bond_price`, `bond_future_price` | Price bonds and bond futures with full analytics |
| FX Pricing | `~~fx-pricing` | `fx_spot_price`, `fx_forward_price` | FX spot and forward rate pricing |
| Interest Rate Curves | `~~ir-curves` | `interest_rate_curve`, `inflation_curve` | Government yield curves and inflation breakevens |
| Credit Curves | `~~credit-curves` | `credit_curve` | Credit spread curves by issuer type |
| FX Curves | `~~fx-curves` | `fx_forward_curve` | FX forward point curves |
| Options | `~~options` | `option_value`, `option_template_list` | Option valuation with Greeks |
| Swaps | `~~swaps` | `ir_swap` | Interest rate swap pricing |
| Volatility Surfaces | `~~volatility` | `fx_vol_surface`, `equity_vol_surface` | FX and equity implied vol surfaces |
| Quantitative Analytics | `~~qa` | `qa_ibes_consensus`, `qa_company_fundamentals`, `qa_historical_equity_price`, `qa_macroeconomic` | Analyst estimates, fundamentals, prices, macro data |
| Time Series | `~~time-series` | `tscc_historical_pricing_summaries` | Historical pricing summaries (interday/intraday) |
| Fixed Income Analytics | `~~yieldbook` | `yieldbook_bond_reference`, `yieldbook_cashflow`, `yieldbook_scenario`, `fixed_income_risk_analytics` | Bond reference data, cashflows, scenarios, OAS/duration |
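
The sketch that follows shows one way a client might use this table: look up a category's tools, then build an MCP `tools/call` request with the exact tool name. The tool names and placeholders come from the table. The `build_tool_call` helper and the use of a placeholder as a lookup key are for illustration.

```python
import json

# A subset of the table: placeholder -> exact tool names.
TOOLS_BY_PLACEHOLDER = {
    "~~bond-pricing": ["bond_price", "bond_future_price"],
    "~~fx-pricing": ["fx_spot_price", "fx_forward_price"],
    "~~swaps": ["ir_swap"],
}


def build_tool_call(request_id, placeholder, tool, arguments):
    """Hypothetical helper: serialize an MCP tools/call request (JSON-RPC 2.0)."""
    # Reject names outside the category, since tools are matched by exact name.
    if tool not in TOOLS_BY_PLACEHOLDER[placeholder]:
        raise ValueError(f"{tool} is not listed under {placeholder}")
    return json.dumps({
        "jsonrpc": "2.0",
        "id": request_id,
        "method": "tools/call",
        "params": {"name": tool, "arguments": arguments},
    })


# Placeholder argument name and dummy value; use the name from the tool's inputSchema.
message = build_tool_call(1, "~~bond-pricing", "bond_price", {"<argument name>": "EXAMPLE_ISIN"})
print(message)
```

The real argument names are in each tool's `inputSchema`, which an MCP server returns from `tools/list`.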

## Complete Tool Reference

### Bond Domain
- **`bond_price`**: Calculates bond pricing, valuation, and analytics. Accepts an ISIN, RIC, CUSIP, or AssetId. Returns yield, duration, convexity, DV01, and accrued interest. Supports what-if scenarios via price or yield overrides.
- **`bond_future_price`**: Calculates bond future pricing and analytics. Returns fair value, the cheapest-to-deliver bond, the delivery basket, conversion factors, and contract DV01.
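
A minimal sketch of how price, duration, convexity, and DV01 relate to yield, assuming a fixed-rate bullet bond valued on a coupon date (so accrued interest is zero). It uses textbook formulas, which may differ from the tool's conventions. The `bond_analytics` function and all inputs are hypothetical.

```python
def bond_analytics(coupon_rate, ytm, years, freq=2, face=100.0):
    """Hypothetical helper. Assumes settlement on a coupon date and whole years."""
    n = years * freq
    coupon = face * coupon_rate / freq
    r = ytm / freq  # yield per coupon period
    # (period number, cashflow); principal is repaid with the last coupon.
    flows = [(k, coupon + (face if k == n else 0.0)) for k in range(1, n + 1)]

    price = sum(cf / (1 + r) ** k for k, cf in flows)
    macaulay = sum(k / freq * cf / (1 + r) ** k for k, cf in flows) / price
    modified = macaulay / (1 + r)
    # Second derivative of price with respect to annual yield, divided by price.
    convexity = sum(k * (k + 1) * cf / (1 + r) ** (k + 2) for k, cf in flows) / (price * freq**2)
    dv01 = modified * price * 1e-4  # price change per 1 bp, per `face` notional
    return {"price": price, "modified_duration": modified, "convexity": convexity, "dv01": dv01}


# Illustrative inputs: a base case and a what-if yield override 50 bp higher.
base = bond_analytics(coupon_rate=0.04, ytm=0.04, years=10)
what_if = bond_analytics(coupon_rate=0.04, ytm=0.045, years=10)
print(base, what_if)
```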

### FX Domain
- **`fx_spot_price`**: Prices FX spot rates for ISO currency pairs. Returns mid, bid, and ask rates.
- **`fx_forward_price`**: Prices FX forwards at specific tenors or dates. Returns forward points, outright rates, and carry.
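
Forward points are the gap between the outright forward rate and spot, quoted in pips. A minimal sketch, assuming covered interest parity, simple ACT/360 rates for both currencies, and a pip size of 0.0001. The tool may derive its forwards differently (for example, from quoted points). The `fx_forward` function and its inputs are hypothetical.

```python
def fx_forward(spot, base_rate, quote_rate, days, pip=0.0001):
    """Hypothetical helper: spot is quote currency per unit of base currency."""
    t = days / 360  # assumption: ACT/360 for both currencies
    # Covered interest parity: grow each currency at its own deposit rate.
    outright = spot * (1 + quote_rate * t) / (1 + base_rate * t)
    points = (outright - spot) / pip
    return outright, points


# Illustrative inputs, not market data.
bid, ask = 1.0999, 1.1001
mid = (bid + ask) / 2
outright, points = fx_forward(mid, base_rate=0.03, quote_rate=0.05, days=90)
print(outright, points)
```

Points are positive here because the quote currency carries the higher interest rate.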

### Curves Domain
- **`interest_rate_curve`**: Government yield curves. Used in two phases: list the available curves, then calculate curve points. Returns par and zero rates, discount factors, and forward rates.
- **`credit_curve`**: Credit spread curves. Search by country and issuer type (Corporate, Sovereign, Agency, etc.), then calculate the spread term structure.
- **`inflation_curve`**: Inflation breakeven curves. Search by country or currency, then calculate breakeven rates and real yields.
- **`fx_forward_curve`**: FX forward point curves. List the available curves, then calculate forward points across all standard tenors.
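
Zero rates, discount factors, and forward rates are different views of one curve, and a breakeven links nominal and real yields. A minimal sketch of these conversions, assuming continuously compounded zero rates and the Fisher relation for breakevens. The tools may use other conventions. All function names and inputs are hypothetical.

```python
import math


def discount_factor(zero_rate, t):
    """Present value of 1 paid in t years (assumes continuous compounding)."""
    return math.exp(-zero_rate * t)


def forward_rate(z1, t1, z2, t2):
    """Continuously compounded rate between t1 and t2 implied by two zero rates."""
    return math.log(discount_factor(z1, t1) / discount_factor(z2, t2)) / (t2 - t1)


def breakeven(nominal_yield, real_yield):
    """Inflation rate that equates nominal and real yields (Fisher relation)."""
    return (1 + nominal_yield) / (1 + real_yield) - 1


# Illustrative inputs, not market data.
print(discount_factor(0.04, 2))
print(forward_rate(0.03, 1, 0.04, 2))
print(breakeven(0.04, 0.015))
```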

### Swaps Domain
- **`ir_swap`**: Prices interest rate swaps. Used in two phases: list templates by currency and index, then price swaps at the specified tenors. Returns par rates, DV01, and NPV.
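
A minimal sketch of how par rate, NPV, and DV01 fit together for a spot-starting swap. It assumes one curve for both discounting and projection, annual fixed payments with an accrual fraction of 1, and continuously compounded zero rates. The function names and inputs are hypothetical.

```python
import math


def price_swap(zero_rates, fixed_rate, notional):
    """Hypothetical helper: (par rate, NPV to the fixed-rate payer).

    Assumes zero_rates[i] is the zero rate for year i + 1 (single-curve pricing).
    """
    dfs = [math.exp(-z * t) for t, z in enumerate(zero_rates, start=1)]
    annuity = sum(dfs)  # value of receiving 1 on every fixed payment date
    par = (1 - dfs[-1]) / annuity  # floating leg value divided by the annuity
    npv = notional * (par - fixed_rate) * annuity
    return par, npv


def swap_dv01(zero_rates, fixed_rate, notional):
    """Change in payer NPV when every zero rate rises by 1 bp."""
    bumped = [z + 1e-4 for z in zero_rates]
    return price_swap(bumped, fixed_rate, notional)[1] - price_swap(zero_rates, fixed_rate, notional)[1]


# Illustrative 5-year curve, not market data.
curve = [0.030, 0.032, 0.034, 0.035, 0.036]
par, npv = price_swap(curve, fixed_rate=0.035, notional=1_000_000)
print(par, npv, swap_dv01(curve, 0.035, 1_000_000))
```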

### Options Domain
- **`option_value`**: Values vanilla, barrier, binary, and Asian options. Returns the premium, full Greeks (delta, gamma, vega, theta, rho), and risk metrics.
- **`option_template_list`**: Lists the option templates available for pricing.
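
To show what the premium and the five Greeks measure, here is a minimal sketch for a vanilla European call. It assumes the Black-Scholes model with no dividends, which is a stand-in and not necessarily the model `option_value` uses. The `bs_call` function and its inputs are hypothetical.

```python
import math
from statistics import NormalDist


def bs_call(spot, strike, rate, vol, t):
    """Hypothetical helper. Assumes Black-Scholes, no dividends, t in years."""
    n = NormalDist()
    sqrt_t = math.sqrt(t)
    d1 = (math.log(spot / strike) + (rate + vol**2 / 2) * t) / (vol * sqrt_t)
    d2 = d1 - vol * sqrt_t
    pv_strike = strike * math.exp(-rate * t)
    return {
        "premium": spot * n.cdf(d1) - pv_strike * n.cdf(d2),
        "delta": n.cdf(d1),  # per unit move in spot
        "gamma": n.pdf(d1) / (spot * vol * sqrt_t),  # change in delta per unit of spot
        "vega": spot * n.pdf(d1) * sqrt_t,  # per 1.00 change in volatility
        # Per year of elapsed time.
        "theta": -spot * n.pdf(d1) * vol / (2 * sqrt_t) - rate * pv_strike * n.cdf(d2),
        "rho": t * pv_strike * n.cdf(d2),  # per 1.00 change in the rate
    }


# Illustrative at-the-money one-year call.
greeks = bs_call(spot=100, strike=100, rate=0.05, vol=0.20, t=1.0)
print(greeks)
```

Greeks are often rescaled (vega per volatility point, theta per day), so check the units in the tool's output before comparing values.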

### Volatility Domain
- **`fx_vol_surface`**: Generates FX volatility surfaces using the SABR model. Returns the vol surface across tenors and delta strikes.
- **`equity_vol_surface`**: Generates equity implied volatility surfaces. Supports equities and indices via RIC, and futures via RICROOT.
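
A minimal sketch of how SABR parameters produce a volatility smile for one tenor, using Hagan's lognormal approximation with beta fixed at 1. The choice of beta, the use of absolute strikes instead of delta strikes, the `sabr_vol` function, and all parameter values are assumptions. The tool's calibration and parameterization may differ.

```python
import math


def sabr_vol(forward, strike, t, alpha, rho, nu):
    """Hypothetical helper: Hagan implied vol, assuming beta = 1."""
    z = (nu / alpha) * math.log(forward / strike)
    if abs(z) < 1e-10:
        ratio = 1.0  # limit of z / x(z) at the money
    else:
        x = math.log((math.sqrt(1 - 2 * rho * z + z * z) + z - rho) / (1 - rho))
        ratio = z / x
    # Time correction; the terms in (1 - beta) vanish when beta = 1.
    correction = 1 + (rho * nu * alpha / 4 + (2 - 3 * rho**2) * nu**2 / 24) * t
    return alpha * ratio * correction


# Illustrative parameters: alpha sets the level, rho the skew, nu the curvature.
smile = {k: sabr_vol(1.10, k, t=1.0, alpha=0.10, rho=-0.2, nu=0.5) for k in (1.00, 1.10, 1.20)}
print(smile)
```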

### Quantitative Analytics Domain
- **`qa_ibes_consensus`**: Forward-looking IBES analyst consensus estimates (EPS, revenue, EBITDA, DPS), with analyst count, dispersion, and high/low ranges.
- **`qa_company_fundamentals`**: Reported company financials (income statement and balance sheet metrics) for historical fiscal years.
- **`qa_historical_equity_price`**: Historical equity prices with OHLCV, total returns, and beta.
- **`qa_macroeconomic`**: Macroeconomic indicators database. Search by mnemonic or description, then retrieve the latest values or a time series.
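
A minimal sketch of two derived statistics mentioned in this list. It assumes dispersion is the sample standard deviation divided by the absolute mean, and beta is the covariance with market returns divided by the market variance. The tools may define these differently (for example, the beta window or benchmark). The function names and inputs are hypothetical.

```python
from statistics import mean, stdev


def consensus(estimates):
    """Hypothetical helper: summarize individual analyst estimates."""
    avg = mean(estimates)
    return {
        "mean": avg,
        "count": len(estimates),
        "high": max(estimates),
        "low": min(estimates),
        "dispersion": stdev(estimates) / abs(avg),  # assumed definition
    }


def beta(stock_returns, market_returns):
    """Slope of stock returns regressed on market returns."""
    ms, mm = mean(stock_returns), mean(market_returns)
    cov = sum((s - ms) * (m - mm) for s, m in zip(stock_returns, market_returns))
    var = sum((m - mm) ** 2 for m in market_returns)
    return cov / var  # the (n - 1) divisors cancel


# Illustrative inputs, not real estimates or returns.
print(consensus([1.9, 2.0, 2.1, 2.4]))
print(beta([0.02, -0.01, 0.03], [0.01, -0.01, 0.02]))
```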

### Time Series Domain
- **`tscc_historical_pricing_summaries`** — Historical pricing summaries for any RIC. Supports interday (daily, weekly, monthly) and intraday (1min to 1hr) intervals.

### Fixed Income Analytics (YieldBook) Domain
- **`yieldbook_bond_reference`**: Bond reference data (security type, sector, ratings, coupon, maturity, issuer).
- **`yieldbook_cashflow`**: Bond cashflow projections (future coupon and principal payment schedules).
- **`yieldbook_scenario`**: Bond scenario analysis (price and yield under parallel rate shifts).
- **`fixed_income_risk_analytics`**: Bond risk analytics (OAS, effective duration, key rate durations, convexity).
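
Cashflows, parallel-shift scenarios, and effective duration build on one another: reprice the cashflows under up and down shifts, then take finite differences. A minimal sketch, assuming fixed (option-free) cashflows, a flat continuously compounded rate, and a 25 bp shift. It does not model OAS or rate-dependent cashflows. The function names and inputs are hypothetical.

```python
import math


def present_value(cashflows, rate, shift=0.0):
    """Hypothetical helper: discount (years, amount) pairs at a flat shifted rate."""
    return sum(amount * math.exp(-(rate + shift) * t) for t, amount in cashflows)


def effective_risk(cashflows, rate, shift=0.0025):
    """Effective duration and convexity from central differences."""
    base = present_value(cashflows, rate)
    up = present_value(cashflows, rate, shift)
    down = present_value(cashflows, rate, -shift)
    duration = (down - up) / (2 * base * shift)
    convexity = (down + up - 2 * base) / (base * shift**2)
    return duration, convexity


# Illustrative 3-year annual 4% bond per 100 face value.
flows = [(1, 4.0), (2, 4.0), (3, 104.0)]
scenarios = {bp: present_value(flows, 0.04, bp / 10_000) for bp in (-100, 0, 100)}
print(scenarios, effective_risk(flows, 0.04))
```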
