# LSEG Financial Analytics Plugin

Price bonds, analyze yield curves, evaluate FX carry trades, value options, and build macro dashboards using LSEG financial data and analytics.

## What This Plugin Does

This plugin packages LSEG's financial analytics MCP tools into 8 high-level workflows for common financial analysis tasks. Instead of making you call individual tools one at a time, each command orchestrates 4-5 tools into a single cohesive analysis.

## Commands

| Command | Description |
|---------|-------------|
| `/analyze-bond-rv` | Analyze bond relative value with spread decomposition and scenario stress testing |
| `/analyze-fx-carry` | Evaluate FX carry trade opportunities with spot, forwards, vol surface, and historical context |
| `/research-equity` | Generate an equity research snapshot with consensus estimates, fundamentals, and price performance |
| `/analyze-swap-curve` | Analyze the swap curve with government and inflation overlays for curve trade ideas |
| `/analyze-option-vol` | Analyze option volatility with vol surface, Greeks, and implied vs realized comparison |
| `/review-fi-portfolio` | Review a fixed income portfolio with pricing, cashflows, and scenario analysis |
| `/macro-rates` | Build a macro and rates dashboard with economic indicators, yield curves, and swap spreads |
| `/analyze-bond-basis` | Analyze bond futures basis with cheapest-to-deliver (CTD) identification and implied repo rate |
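
To give a sense of the arithmetic behind `/analyze-bond-basis`, here is a minimal sketch of gross basis, implied repo, and CTD selection using the textbook formulas. It is not the plugin's implementation: the class, function names, and numbers are hypothetical, and it assumes an ACT/360 day count with no coupon paid before delivery.

```python
from dataclasses import dataclass


@dataclass
class Deliverable:
    """Hypothetical record for one bond in the delivery basket (prices per 100)."""
    name: str
    clean_price: float
    accrued_now: float        # accrued interest at purchase settlement
    accrued_delivery: float   # accrued interest at futures delivery
    conversion_factor: float


def gross_basis(bond: Deliverable, futures_price: float) -> float:
    # Clean price minus the conversion-factor-adjusted futures price.
    return bond.clean_price - futures_price * bond.conversion_factor


def implied_repo(bond: Deliverable, futures_price: float, days: int) -> float:
    # Annualized return from buying the bond now and delivering it into the future.
    # Assumptions: ACT/360 day count, no coupon paid before delivery.
    purchase = bond.clean_price + bond.accrued_now
    invoice = futures_price * bond.conversion_factor + bond.accrued_delivery
    return (invoice / purchase - 1) * 360 / days


def cheapest_to_deliver(basket, futures_price: float, days: int) -> Deliverable:
    # One common rule: the CTD is the bond with the highest implied repo rate.
    return max(basket, key=lambda b: implied_repo(b, futures_price, days))


# Hypothetical inputs, not LSEG data.
basket = [
    Deliverable("BOND_A", 99.50, 0.50, 1.50, 0.90),
    Deliverable("BOND_B", 104.80, 0.60, 1.80, 0.95),
]
ctd = cheapest_to_deliver(basket, futures_price=110.0, days=90)
print(ctd.name)  # BOND_B
```

Ranking by implied repo rather than gross basis accounts for the carry earned on each bond between purchase and delivery.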

## Skills

Each command is backed by a corresponding skill that provides deep domain knowledge:

| Skill | Domain Knowledge |
|-------|-----------------|
| `bond-relative-value` | Spread frameworks, G-spread/Z-spread/OAS, rich-cheap analysis |
| `fx-carry-trade` | Carry mechanics, carry-to-vol ratios, G10 and EM carry dynamics |
| `equity-research` | IBES consensus interpretation, fundamental analysis, valuation metrics |
| `swap-curve-strategy` | Swap curve construction, curve trades, real rate analysis |
| `option-vol-analysis` | Vol surface interpretation, SABR model, Greeks, implied vs realized vol |
| `fixed-income-portfolio` | Portfolio analytics, key rate duration, cashflow analysis, scenario testing |
| `macro-rates-monitor` | Macro indicators, yield curve shapes, real rates, financial conditions |
| `bond-futures-basis` | CTD mechanics, basis calculation, implied repo, delivery options |
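
As a rough illustration of two measures in this table, the sketch below computes a carry-to-vol ratio (`fx-carry-trade`) and realized vol for comparison with implied vol (`option-vol-analysis`). The function names and inputs are hypothetical, and the conventions (simple annualization, 252 trading days, close-to-close log returns) are assumptions that may differ from the ones the skills use.

```python
from math import log, sqrt
from statistics import stdev


def fx_carry(spot: float, forward: float, years: float) -> float:
    # Annualized return from buying the base currency forward if spot is unchanged.
    # Assumptions: rates quoted as quote currency per unit of base, simple annualization.
    return (spot / forward - 1) / years


def carry_to_vol(carry: float, implied_vol: float) -> float:
    # Carry earned per unit of implied volatility.
    return carry / implied_vol


def realized_vol(closes: list) -> float:
    # Sample standard deviation of daily log returns, annualized.
    # Assumption: 252 trading days per year.
    returns = [log(b / a) for a, b in zip(closes, closes[1:])]
    return stdev(returns) * sqrt(252)


# Hypothetical inputs, not LSEG data.
implied = 0.10
carry = fx_carry(spot=150.0, forward=148.5, years=0.25)
ratio = carry_to_vol(carry, implied)
vol_premium = implied - realized_vol([150.0, 150.6, 149.9, 150.4, 150.1])
print(f"carry={carry:.2%} carry-to-vol={ratio:.2f}")  # carry=4.04% carry-to-vol=0.40
```

A positive `vol_premium` means options are pricing in more movement than the sample period delivered.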

## Integrations

This plugin connects to the **LFA MCP Server**, which provides access to LSEG financial data and analytics across these domains:

- **Bond Pricing** — Bond and bond future valuation
- **FX Pricing** — Spot and forward rates
- **Curves** — Interest rate, credit, inflation, and FX forward curves
- **Swaps** — Interest rate swap pricing
- **Options** — Option valuation with full Greeks
- **Volatility** — FX and equity implied volatility surfaces
- **Quantitative Analytics** — Analyst estimates, company fundamentals, equity prices, macro data
- **Time Series** — Historical pricing summaries
- **YieldBook** — Fixed income reference data, cashflows, scenarios, and risk analytics

See [CONNECTORS.md](CONNECTORS.md) for the complete tool reference.
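
Workflows combine outputs from several of these domains. As a minimal sketch, a bond yield (Bond Pricing) and a government curve (Curves) are enough to compute a G-spread. The function names and numbers below are hypothetical, no MCP tools are called, and linear interpolation is an assumption rather than the server's documented method.

```python
from bisect import bisect_left


def interpolate(curve, tenor: float) -> float:
    # curve: (tenor in years, yield in percent) pairs sorted by tenor.
    # Assumption: linear interpolation, no extrapolation beyond the curve.
    tenors = [t for t, _ in curve]
    if not tenors[0] <= tenor <= tenors[-1]:
        raise ValueError("tenor outside curve range")
    i = max(bisect_left(tenors, tenor), 1)
    (t0, y0), (t1, y1) = curve[i - 1], curve[i]
    return y0 + (y1 - y0) * (tenor - t0) / (t1 - t0)


def g_spread_bp(bond_yield: float, maturity: float, govt_curve) -> float:
    # Bond yield over the maturity-matched government yield, in basis points.
    return (bond_yield - interpolate(govt_curve, maturity)) * 100


# Hypothetical inputs, not LSEG data.
govt_curve = [(2.0, 4.0), (5.0, 3.7), (10.0, 4.2)]
spread = g_spread_bp(bond_yield=5.1, maturity=7.0, govt_curve=govt_curve)
print(round(spread))  # 120
```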

## Installation

```
claude plugins add LSEG
```

## Requirements

- Access to the LSEG MCP Server with valid credentials
- LSEG data entitlements for the relevant product offerings
