---
description: Analyze the bond futures basis with CTD identification, implied repo rate, and basis trade assessment
argument-hint: "<bond future RIC e.g. FGBLc1>"
---

# Analyze Bond Futures Basis

> This command uses LSEG bond future pricing, bond pricing, yield curves, and historical data tools. See [CONNECTORS.md](../CONNECTORS.md) for available tools.

Analyze the bond futures basis by pricing the future, identifying the cheapest-to-deliver (CTD) bond, computing gross and net basis, and assessing basis trade opportunities.

See the **bond-futures-basis** skill for domain knowledge on basis mechanics and trading strategies.

## Workflow

### 1. Gather Input

Ask the user for:
- Bond future RIC (required) — e.g., FGBLc1 (Euro Bund), TYc1 (US 10Y Note), FFIc1 (UK Gilt)
- Market data date (optional, defaults to today)

### 2. Price the Bond Future

Call `bond_future_price` with the future RIC.

Extract: fair price, CTD bond identifier, delivery basket with conversion factors, contract DV01, delivery dates.
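As a rough cross-check on the reported CTD, the sketch below ranks a delivery basket by clean price minus futures price times conversion factor. This is the at-delivery criterion, used here as a simplification; before delivery, ranking by highest implied repo is the more usual test. The `Deliverable` fields, the function name, and all numbers are hypothetical and do not reflect the tool's response schema.

```python
from dataclasses import dataclass


@dataclass(frozen=True)
class Deliverable:
    # Hypothetical fields; map them from the actual tool responses.
    bond_id: str
    clean_price: float  # per 100 face value
    conversion_factor: float


def cheapest_at_delivery(basket: list, futures_price: float) -> Deliverable:
    """Return the bond costing least relative to what the short receives.

    Assumption: carry is ignored, so this is only exact on the delivery date.
    """
    return min(
        basket,
        key=lambda b: b.clean_price - futures_price * b.conversion_factor,
    )


# Placeholder inputs, not market data.
basket = [
    Deliverable("BOND_A", 98.0, 0.75),   # 98.0 - 97.5 = 0.5
    Deliverable("BOND_B", 104.2, 0.80),  # 104.2 - 104.0 = 0.2
]
ctd = cheapest_at_delivery(basket, futures_price=130.0)
print(ctd.bond_id)  # prints BOND_B
```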

### 3. Price the CTD Bond

Call `bond_price` for the CTD identifier from Step 2.

Extract: clean/dirty price, yield, duration, DV01, accrued interest, coupon.

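Compute: gross basis, invoice price, carry to delivery, net basis. Carry and net basis depend on a financing rate, so finalize them with the repo proxy from Step 4.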
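A minimal sketch of these four quantities using textbook definitions, assuming no coupon is paid between settlement and delivery, simple-interest financing of the dirty price, and an ACT/360 money-market basis by default. The function name, parameters, and numbers are hypothetical.

```python
def basis_metrics(clean, accrued_now, accrued_delivery, futures, cf,
                  repo, days, day_basis=360):
    """Hypothetical helper. Prices per 100 face; repo as a decimal rate.

    Assumption: no coupon falls between settlement and delivery.
    """
    dirty = clean + accrued_now
    gross_basis = clean - futures * cf
    # The short receives the converted futures price plus accrued at delivery.
    invoice_price = futures * cf + accrued_delivery
    # Carry = coupon accrual earned minus the cost of financing the bond.
    coupon_income = accrued_delivery - accrued_now
    financing_cost = dirty * repo * days / day_basis
    carry = coupon_income - financing_cost
    return {
        "gross_basis": gross_basis,
        "invoice_price": invoice_price,
        "carry": carry,
        "net_basis": gross_basis - carry,
    }


# Placeholder inputs, not market data.
metrics = basis_metrics(clean=97.4, accrued_now=1.0, accrued_delivery=1.5,
                        futures=130.0, cf=0.75, repo=0.03, days=90)
print(round(metrics["net_basis"], 3))  # prints 0.138
```

When financing costs exceed coupon accrual, carry is negative and the net basis sits above the gross basis, as in these placeholder numbers.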

### 4. Compute Implied Repo Rate

Call `interest_rate_curve` (list then calculate) for the future's currency. Use short-end rate as repo proxy.

Compute implied repo rate and compare to market repo.
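The implied repo rate is the annualized return from buying the bond today and delivering it into the future. One way to sketch it, assuming no interim coupon and simple interest; the function name and numbers are hypothetical. EUR and USD money markets generally quote ACT/360 and GBP ACT/365, so `day_basis` should match the proxy rate.

```python
def implied_repo(dirty_price, invoice_price, days, day_basis=360):
    """Hypothetical helper: annualized cash-and-carry return as a decimal.

    Assumption: no coupon is received before delivery.
    """
    holding_return = (invoice_price - dirty_price) / dirty_price
    return holding_return * day_basis / days


# Placeholder inputs, not market data.
irr = implied_repo(dirty_price=98.4, invoice_price=99.0, days=90)
market_repo = 0.03  # stand-in for the short-end curve rate
spread_bp = (irr - market_repo) * 10_000  # negative: implied below market
print(f"{irr:.4%}")  # prints 2.4390%
```

Under these assumptions, net basis equals `dirty_price * (market_repo - irr) * days / day_basis`, so a positive net basis and an implied repo below market repo carry the same information.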

### 5. Track Historical Basis

Call `tscc_historical_pricing_summaries` for both the future and the CTD bond with `tenor: "3M"` and `interval: "P1D"` (three months of daily data).

Assess: basis trend, volatility, and historical range.
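A possible way to summarize the two series, assuming each has been reduced to a date-to-closing-price mapping and that one conversion factor applies to the whole window. Trend is measured simply as last minus first, and volatility as the sample standard deviation of daily changes. The function name, date labels, and prices are hypothetical.

```python
from statistics import stdev


def summarize_basis(bond_clean, future, cf):
    """Hypothetical helper: gross-basis statistics over shared dates.

    Assumption: keys sort chronologically, at least three dates overlap,
    and `cf` is valid for the whole window.
    """
    dates = sorted(bond_clean.keys() & future.keys())  # align on common dates
    basis = [bond_clean[d] - future[d] * cf for d in dates]
    changes = [b - a for a, b in zip(basis, basis[1:])]
    return {
        "latest": basis[-1],
        "trend": basis[-1] - basis[0],
        "daily_vol": stdev(changes),
        "low": min(basis),
        "high": max(basis),
    }


# Placeholder series, not market data.
bond = {"D1": 97.40, "D2": 97.60, "D3": 97.50, "D4": 97.30}
fut = {"D1": 130.0, "D2": 130.2, "D3": 130.0, "D4": 129.8}
summary = summarize_basis(bond, fut, cf=0.75)
```

A continuation RIC may roll to a new contract inside the window, which can change the conversion factor and the CTD; a jump around the roll date likely reflects that rather than a real basis move.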

### 6. Sovereign Credit Context

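Call `credit_curve` for the sovereign that issues the deliverable bonds (e.g., "DE" for Bund, "US" for Treasury). Use the result as context for the assessment; it is not an input to the basis calculation.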

### 7. Synthesize the Report

Present: future summary table, CTD bond analytics, basis calculation table (gross/net basis, implied repo vs market repo), historical context, and trade recommendation (long basis / short basis / neutral).
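The recommendation could start from a simple rule on the implied-versus-market repo spread, sketched below. The function name and both thresholds are hypothetical placeholders, not calibrated values, and the result is only a first signal to weigh against the historical and credit context.

```python
def basis_signal(implied_repo, market_repo, long_bp=5.0, short_bp=25.0):
    """Hypothetical rule; thresholds in basis points are assumptions."""
    spread_bp = (implied_repo - market_repo) * 10_000
    if spread_bp > long_bp:
        # Buy the CTD, sell the future: earns implied repo, pays market repo.
        return "long basis"
    if spread_bp < -short_bp:
        # Sell the CTD, buy the future: takes the short side of delivery options.
        return "short basis"
    return "neutral"


# Placeholder rates, not market data.
signal = basis_signal(implied_repo=0.0244, market_repo=0.0300)
print(signal)  # prints short basis
```

The thresholds are asymmetric because implied repo often sits somewhat below market repo, reflecting the delivery options held by the futures short; a small negative spread is therefore not by itself a reason to sell the basis.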

## Output Format

Lead with the basis trade assessment (long/short/neutral) and the implied vs. market repo comparison. Follow with the detailed analytics tables.
