---
description: Analyze a bond's relative value vs yield curves and credit spreads with scenario stress testing
argument-hint: "<ISIN, RIC, or CUSIP> [vs benchmark]"
---

# Analyze Bond Relative Value

> This command uses LSEG bond pricing, yield curves, credit curves, and scenario analysis tools. See [CONNECTORS.md](../CONNECTORS.md) for available tools.

Perform relative value analysis on one or more bonds by combining pricing analytics, yield curve context, credit spread decomposition, and rate shock scenarios.

See the **bond-relative-value** skill for domain knowledge on spread frameworks and rich/cheap assessment.

## Workflow

### 1. Gather Bond Identifiers

Ask the user for:
- Bond identifier(s): ISIN, RIC, or CUSIP (required)
- Benchmark bond for comparison (optional)
- Valuation date (optional, defaults to today)
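
A minimal sketch of collecting these inputs and guessing the identifier type from its shape. `RvRequest` and `classify_identifier` are hypothetical names, not part of the LSEG tools. The sketch assumes a format-only check (no check-digit validation) and treats anything that is neither ISIN-shaped nor CUSIP-shaped as a RIC.

```python
import re
from dataclasses import dataclass, field
from datetime import date
from typing import Optional

# ISIN shape: 2-letter prefix, 9 alphanumerics, 1 check digit.
ISIN_SHAPE = re.compile(r"[A-Z]{2}[A-Z0-9]{9}[0-9]")
# CUSIP shape: 8 characters plus 1 check digit.
CUSIP_SHAPE = re.compile(r"[A-Z0-9*@#]{8}[0-9]")


def classify_identifier(identifier: str) -> str:
    """Hypothetical helper: guess the identifier type from its format only."""
    value = identifier.strip().upper()
    if ISIN_SHAPE.fullmatch(value):
        return "ISIN"
    if CUSIP_SHAPE.fullmatch(value):
        return "CUSIP"
    return "RIC"  # assumption: anything else is passed through as a RIC


@dataclass
class RvRequest:
    """Hypothetical container for the inputs gathered in this step."""
    identifiers: list[str]                                    # required
    benchmark: Optional[str] = None                           # optional
    valuation_date: date = field(default_factory=date.today)  # defaults to today


# Placeholder string with an ISIN shape; not a real security.
request = RvRequest(identifiers=["XX0000000000"])
print(classify_identifier(request.identifiers[0]))  # ISIN
```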

### 2. Price the Bond(s)

Call `bond_price` with the identifier(s).

Extract: clean/dirty price, yield, duration, convexity, DV01, currency.

If a benchmark was provided, price it as well.
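
The extracted fields are related, so they can be sanity-checked against each other: accrued interest is dirty minus clean price, and DV01 is approximately modified duration times dirty price times one basis point. A minimal sketch, assuming prices and DV01 are quoted per 100 face and that duration means modified duration. The `BondAnalytics` fields and all numbers are hypothetical, not the `bond_price` response schema.

```python
from dataclasses import dataclass


@dataclass(frozen=True)
class BondAnalytics:
    """Hypothetical container; field names are not the bond_price schema."""
    clean_price: float   # per 100 face
    dirty_price: float   # per 100 face
    yield_pct: float
    mod_duration: float  # assumption: modified duration
    convexity: float
    dv01: float          # assumption: per 100 face
    currency: str

    @property
    def accrued(self) -> float:
        """Accrued interest = dirty price minus clean price."""
        return self.dirty_price - self.clean_price

    @property
    def implied_dv01(self) -> float:
        """First-order price change for a 1bp (0.0001) yield move."""
        return self.mod_duration * self.dirty_price * 0.0001


# Illustrative values only.
bond = BondAnalytics(98.50, 99.75, 5.60, 6.0, 50.0, 0.0599, "USD")
print(bond.accrued)                # 1.25
print(f"{bond.implied_dv01:.5f}")  # 0.05985
```

A large gap between `dv01` and `implied_dv01` may indicate a different quoting convention, such as DV01 per position or Macaulay duration.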

### 3. Get the Risk-Free Yield Curve

Call `interest_rate_curve` (list the available curves, then calculate) for the bond's currency.

Interpolate the curve at the bond's maturity, then compute G-spread = bond yield minus the interpolated government curve yield.
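
A minimal sketch of the G-spread calculation, assuming linear interpolation (the step does not prescribe a method), a curve given as sorted `(years, yield in percent)` points, and bond and curve yields on the same compounding basis. The function names and numbers are hypothetical, not `interest_rate_curve` output.

```python
from bisect import bisect_left


def interpolate(curve: list[tuple[float, float]], years: float) -> float:
    """Hypothetical helper: linear interpolation on points sorted by tenor."""
    tenors = [t for t, _ in curve]
    if not tenors[0] <= years <= tenors[-1]:
        raise ValueError("maturity is outside the curve range")
    i = bisect_left(tenors, years)
    if tenors[i] == years:  # exact tenor match, no interpolation needed
        return curve[i][1]
    (t0, y0), (t1, y1) = curve[i - 1], curve[i]
    return y0 + (y1 - y0) * (years - t0) / (t1 - t0)


def g_spread_bp(bond_yield_pct: float, curve: list[tuple[float, float]],
                years: float) -> float:
    """Bond yield minus interpolated curve yield, converted from % to bp."""
    return (bond_yield_pct - interpolate(curve, years)) * 100


# Illustrative values only.
govt_curve = [(2.0, 4.0), (5.0, 4.2), (10.0, 4.5)]
print(f"{g_spread_bp(5.60, govt_curve, 7.5):.1f}")  # 125.0
```

Here the 7.5-year point falls halfway between 4.2% and 4.5%, giving 4.35%, so a 5.60% bond yield implies a 125bp G-spread.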

### 4. Get the Credit Spread Curve

Call `credit_curve` (search by country/issuerType, then calculate).

Compute residual spread = bond G-spread minus the credit curve spread at the matching maturity. A positive residual means the bond pays more spread than the curve implies (cheap); a negative residual means it pays less (rich).
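
A minimal sketch of the residual and the rich/cheap rule, assuming both spreads are in basis points and measured against the same government curve. The function name, the `tolerance_bp` band, the "fair" label, and the numbers are hypothetical additions; with the default tolerance of zero, the sign alone decides.

```python
def assess(g_spread_bp: float, curve_spread_bp: float,
           tolerance_bp: float = 0.0) -> tuple[float, str]:
    """Hypothetical helper: return (residual in bp, rich/cheap label)."""
    residual = g_spread_bp - curve_spread_bp
    if residual > tolerance_bp:
        return residual, "cheap"  # wider than the credit curve
    if residual < -tolerance_bp:
        return residual, "rich"   # tighter than the credit curve
    return residual, "fair"       # assumption: inside the tolerance band


# Illustrative values only.
print(assess(125.0, 110.0))                   # (15.0, 'cheap')
print(assess(90.0, 95.0))                     # (-5.0, 'rich')
print(assess(90.0, 95.0, tolerance_bp=10.0))  # (-5.0, 'fair')
```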

### 5. Run Scenario Analysis

Call `yieldbook_scenario` with parallel rate shifts: -100bp, -50bp, 0bp, +50bp, +100bp.

Extract the price change and P&L under each scenario.
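
The scenario results can be cross-checked with a second-order duration and convexity approximation. This is a sketch of that approximation, not the method `yieldbook_scenario` uses. It assumes modified duration, unscaled convexity (quoting conventions vary), and prices per 100 face; the function name, notional, and numbers are hypothetical.

```python
SHIFTS_BP = (-100, -50, 0, 50, 100)


def approx_scenarios(dirty_price: float, mod_duration: float, convexity: float,
                     notional: float) -> dict[int, tuple[float, float]]:
    """Hypothetical helper: map shift (bp) to (price change per 100, P&L)."""
    results = {}
    for shift in SHIFTS_BP:
        dy = shift / 10_000  # bp to decimal yield change
        # dP/P is approximately -D * dy + 0.5 * C * dy^2
        relative = -mod_duration * dy + 0.5 * convexity * dy ** 2
        price_change = dirty_price * relative
        results[shift] = (price_change, price_change / 100 * notional)
    return results


# Illustrative values only.
scenarios = approx_scenarios(100.0, 6.0, 50.0, notional=1_000_000)
for shift, (price_change, pnl) in scenarios.items():
    print(f"{shift:+d}bp: {price_change:+.4f} pts, P&L {pnl:+,.0f}")
```

With these inputs the -100bp shift gains 6.25 points while the +100bp shift loses 5.75; the asymmetry comes from the convexity term. Bonds with embedded options can deviate materially from this approximation.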

### 6. Synthesize the Report

Present: bond summary table, spread decomposition (G-spread, credit spread, residual), scenario P&L table, and rich/cheap assessment.

If a benchmark was provided, include a side-by-side comparison.
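
One possible way to lay out the spread decomposition with the benchmark alongside, as a minimal sketch assuming a markdown table and spreads in basis points. The `spread_table` helper, the column names, and the numbers are hypothetical.

```python
def spread_table(bonds: dict[str, tuple[float, float]]) -> str:
    """Hypothetical helper: bonds maps name to (G-spread, credit spread) in bp."""
    rows = {
        "G-spread (bp)": [g for g, _ in bonds.values()],
        "Credit spread (bp)": [c for _, c in bonds.values()],
        "Residual (bp)": [g - c for g, c in bonds.values()],
    }
    # One metric column, then one column per bond.
    lines = [
        "| Metric | " + " | ".join(bonds) + " |",
        "|---" * (len(bonds) + 1) + "|",
    ]
    for label, values in rows.items():
        cells = " | ".join(f"{v:+.1f}" for v in values)
        lines.append(f"| {label} | {cells} |")
    return "\n".join(lines)


# Illustrative values only.
table = spread_table({"Target": (125.0, 110.0), "Benchmark": (90.0, 95.0)})
print(table)
```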

## Output Format

Lead with the rich/cheap assessment and supporting evidence. Follow with spread decomposition and scenario tables.
