---
description: Evaluate FX carry trade opportunities with spot, forwards, vol surface, and historical context
argument-hint: "<currency pair e.g. USDJPY> [tenor e.g. 3M]"
---

# Analyze FX Carry Trade

> This command uses LSEG FX pricing, forward curves, volatility surfaces, and historical data tools. See [CONNECTORS.md](../CONNECTORS.md) for available tools.

Evaluate carry trade opportunities for a currency pair by combining spot rates, forward points, the carry term structure, volatility risk, and historical price context.

See the **fx-carry-trade** skill for domain knowledge on carry frameworks and risk metrics.

## Workflow

### 1. Gather Input

Ask the user for:
- Currency pair (required), e.g., USDJPY, EURUSD, AUDUSD
- Target tenor (optional, defaults to 3M)
- Valuation date (optional, defaults to today)
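
A minimal sketch of how these inputs and their defaults could be normalized. `parse_request` is a hypothetical helper, and the accepted tenor pattern (`ON`, or a number followed by W, M, or Y) is an assumption rather than a list the LSEG tools are known to accept.

```python
import re
from datetime import date
from typing import Optional


def parse_request(args: str, valuation_date: Optional[date] = None) -> dict:
    """Hypothetical helper: turn '<pair> [tenor]' into normalized inputs."""
    parts = args.upper().split()

    # The pair is required: two three-letter currency codes, e.g. USDJPY.
    if not parts or not re.fullmatch(r"[A-Z]{6}", parts[0]):
        raise ValueError("currency pair is required, e.g. USDJPY")

    # Tenor defaults to 3M. Assumption: tenors look like ON, 1W, 3M, 1Y.
    tenor = parts[1] if len(parts) > 1 else "3M"
    if not re.fullmatch(r"ON|\d+[WMY]", tenor):
        raise ValueError(f"unrecognized tenor: {tenor}")

    return {
        "pair": parts[0],
        "tenor": tenor,
        "valuation_date": valuation_date or date.today(),  # defaults to today
    }


request = parse_request("usdjpy")
```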

### 2. Get the Spot Rate

Call `fx_spot_price` with the currency pair.

Extract: mid/bid/ask rates, bid-ask spread.
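
A rough sketch of deriving the mid and expressing the spread in comparable units, assuming bid and ask have already been read from the tool response. `spot_summary` is a hypothetical helper, the pip-size rule (0.01 for JPY-quoted pairs, 0.0001 otherwise) is a simplifying assumption, and the quotes are made-up values.

```python
def spot_summary(pair: str, bid: float, ask: float) -> dict:
    """Hypothetical helper: mid rate and bid-ask spread from a two-way quote."""
    # Assumption: JPY-quoted pairs use a 0.01 pip, all others 0.0001.
    pip = 0.01 if pair.endswith("JPY") else 0.0001
    mid = (bid + ask) / 2
    spread = ask - bid
    return {
        "mid": mid,
        "spread_pips": spread / pip,
        "spread_bp": spread / mid * 1e4,  # spread relative to mid, in basis points
    }


# Made-up quote, for illustration only.
spot = spot_summary("USDJPY", bid=149.99, ask=150.01)
```

The spread in basis points of mid can be compared across pairs, whereas pips cannot.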

### 3. Price the Forward at Target Tenor

Call `fx_forward_price` with the pair and target tenor.

Extract: forward rate, forward points. Compute annualized carry.
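
One way to compute this, as a sketch: treat carry as the return from buying the base currency forward if spot is unchanged at maturity, annualized with simple (non-compounded) scaling. The function names, the long-base sign convention, and the 360-day basis are assumptions, and the rates are made up; the **fx-carry-trade** skill may specify a different convention.

```python
def forward_points(spot: float, forward: float, pip: float) -> float:
    """Hypothetical helper: forward minus spot, expressed in pips."""
    return (forward - spot) / pip


def annualized_carry(spot: float, forward: float, days: int, basis: int = 360) -> float:
    """Hypothetical helper: simple annualized carry for a long-base position.

    Buying the base currency at `forward` earns (spot - forward) per unit
    if spot is unchanged at maturity. Assumption: 360-day basis by default.
    """
    return (spot - forward) / spot * basis / days


# Made-up USDJPY rates for a 90-day forward.
points = forward_points(150.00, 148.50, pip=0.01)
carry = annualized_carry(150.00, 148.50, days=90)
print(f"{points:.0f} pips, {carry:.2%} annualized")  # -150 pips, 4.00% annualized
```

Under this convention, negative forward points mean positive carry for the long-base side; the short-base side has the opposite sign.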

### 4. Map the Full Carry Curve

Call `fx_forward_curve` for the pair in two steps: list the available curves, then calculate the selected one.

Present carry profile across tenors (ON through 1Y): forward points, annualized carry, cumulative carry. Identify the sweet-spot tenor.
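
A minimal sketch of building that profile, assuming the curve has been reduced to `(tenor, days, forward points)` tuples. `carry_curve` is a hypothetical helper and the curve and vol values are made up. The helper reads "cumulative carry" as the un-annualized carry over the tenor. The "sweet spot" is the tenor with the best risk-adjusted carry, measured here by the carry-to-vol ratio.

```python
def carry_curve(spot, curve, pip, side=1, basis=360):
    """Hypothetical helper: carry profile per tenor.

    side is +1 for long base currency, -1 for short base currency.
    Assumption: simple annualization on a 360-day basis.
    """
    rows = []
    for tenor, days, points in curve:
        # Carry earned over the whole tenor if spot is unchanged at maturity.
        cumulative = side * (-points * pip) / spot
        rows.append({
            "tenor": tenor,
            "points": points,
            "cumulative": cumulative,
            "annualized": cumulative * basis / days,
        })
    return rows


# Made-up USDJPY curve: (tenor, days to maturity, forward points in pips).
sample = [("1M", 30, -55.0), ("3M", 90, -150.0), ("1Y", 360, -510.0)]
profile = carry_curve(150.0, sample, pip=0.01)

# Made-up ATM implied vols per tenor, as decimals.
atm_vol = {"1M": 0.115, "3M": 0.10, "1Y": 0.095}

# The sweet spot is the tenor with the best risk-adjusted carry (carry-to-vol ratio).
sweet_spot = max(profile, key=lambda row: row["annualized"] / atm_vol[row["tenor"]])
```

Annualized carry puts tenors on a common footing; cumulative carry shows how far spot can move against the position before that tenor's carry is lost.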

### 5. Assess Volatility Risk

Call `fx_vol_surface` for the pair.

Extract: ATM vol at target tenor, 25-delta risk reversal, 25-delta butterfly.
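
For reference, a common simplified reading of these two quotes is sketched here, where $\sigma_{25C}$ and $\sigma_{25P}$ (notation introduced for illustration) are the implied vols of the 25-delta call and put on the base currency. This is the smile-based butterfly; a market-strangle quote is defined differently.

$$
RR_{25} = \sigma_{25C} - \sigma_{25P}, \qquad BF_{25} = \frac{\sigma_{25C} + \sigma_{25P}}{2} - \sigma_{ATM}
$$

A negative $RR_{25}$ means base-currency puts are priced above calls, so the options market charges more for protection against the move that would hurt a long-base carry position.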

Compute the carry-to-vol ratio = annualized carry / ATM implied vol, with both taken at the target tenor and expressed in the same units.
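
A small sketch of the ratio, taking carry as a decimal and vol in percent. `carry_to_vol` is a hypothetical helper and the inputs are made up.

```python
def carry_to_vol(annualized_carry: float, atm_vol_pct: float) -> float:
    """Hypothetical helper: annualized carry per unit of ATM implied vol.

    annualized_carry is a decimal (0.04 means 4%).
    atm_vol_pct is in percent (10.0 means 10%).
    """
    if atm_vol_pct <= 0:
        raise ValueError("ATM vol must be positive")
    # Convert vol to a decimal so numerator and denominator share units.
    return annualized_carry / (atm_vol_pct / 100)


# Made-up inputs: 4% carry against 10% implied vol.
ratio = carry_to_vol(0.04, 10.0)
print(f"{ratio:.2f}")  # 0.40
```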

### 6. Review Historical Spot Context

Call `tscc_historical_pricing_summaries` for the pair's RIC with `interval: "P1D"`, `tenor: "1Y"`.

Assess: 52-week range, current position in range, trend direction.
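
These three measures could be sketched as follows, assuming the daily history has been reduced to a list of closing rates, oldest first. `spot_context` is a hypothetical helper; using closes for the range and a 50-day simple moving average for trend are illustrative choices, not ones this command prescribes.

```python
from statistics import fmean


def spot_context(closes, window=50):
    """Hypothetical helper: range, position in range, and trend direction."""
    low, high, last = min(closes), max(closes), closes[-1]

    # 0.0 means at the low, 1.0 at the high; 0.5 if the series is flat.
    position = (last - low) / (high - low) if high > low else 0.5

    # Assumption: trend is the last close versus a trailing simple average.
    average = fmean(closes[-window:])
    if last > average:
        trend = "up"
    elif last < average:
        trend = "down"
    else:
        trend = "flat"

    return {"low": low, "high": high, "position": position, "trend": trend}


# Synthetic, steadily rising series standing in for daily closes.
context = spot_context([140.0 + 0.1 * i for i in range(101)])
```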

### 7. Synthesize the Report

Present: carry-to-vol ratio and overall assessment, spot and forward pricing, carry term structure table, vol surface snapshot, historical spot context.

## Output Format

Lead with the carry-to-vol ratio and overall assessment (attractive / moderate / unattractive). Follow with detailed supporting data in tables.
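
A sketch of that layout, with the headline first and one supporting table after it. `assess` and `render_report` are hypothetical helpers, the 0.5 and 0.2 cutoffs are placeholders rather than recommended thresholds, and the overall assessment would normally also weigh skew and spot context.

```python
def assess(ratio, attractive=0.5, moderate=0.2):
    """Hypothetical helper. The default cutoffs are placeholder assumptions."""
    if ratio >= attractive:
        return "attractive"
    if ratio >= moderate:
        return "moderate"
    return "unattractive"


def render_report(pair, ratio, rows):
    """Hypothetical helper: headline, then a markdown term structure table."""
    lines = [
        f"**{pair} carry-to-vol: {ratio:.2f} ({assess(ratio)})**",
        "",
        "| Tenor | Forward points | Annualized carry |",
        "| --- | --- | --- |",
    ]
    # Each row is (tenor, forward points in pips, annualized carry as a decimal).
    lines += [f"| {tenor} | {pts:.1f} | {carry:.2%} |" for tenor, pts, carry in rows]
    return "\n".join(lines)


# Made-up values, for illustration only.
report = render_report("USDJPY", 0.40, [("3M", -150.0, 0.04)])
```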
