---
description: Analyze option volatility with vol surface, Greeks, and implied vs realized vol comparison
argument-hint: "<underlying e.g. .SPX or EURUSD> [strike] [expiry]"
---

# Analyze Option Volatility

> This command uses LSEG volatility surfaces, option pricing, and historical data tools. See [CONNECTORS.md](../CONNECTORS.md) for available tools.

Analyze the volatility environment for an underlying by generating the vol surface, pricing options with full Greeks, and comparing implied vs realized volatility.

See the **option-vol-analysis** skill for domain knowledge on vol surface interpretation and Greeks analysis.

## Workflow

### 1. Gather Input

Ask the user for:
- Underlying asset (required):
  - Equities/indices: RIC format (e.g., "VOD.L@RIC", ".SPX@RIC")
  - Futures: RICROOT format (e.g., "ES@RICROOT", "CL@RICROOT")
  - FX: ISO pair (e.g., "EURUSD", "USDJPY")
- Strike price (optional, defaults to ATM)
- Expiry date or tenor (optional, defaults to 3M)
- Call or Put (optional, defaults to both)

Determine whether the underlying is an equity, index, or future, or an FX pair, to select the correct vol surface tool.
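
The routing decision can be sketched from the identifier format alone. This is a minimal sketch: `select_vol_surface_tool` is a hypothetical helper, and treating any six-letter code as an ISO currency pair and any leading-dot code (such as the `.SPX` in the argument hint) as an index are assumptions.

```python
import re


def select_vol_surface_tool(underlying: str) -> str:
    """Hypothetical helper: map an underlying identifier to a vol surface tool name."""
    symbol = underlying.strip().upper()
    # RIC (equities/indices) and RICROOT (futures) share the same tool.
    if symbol.endswith(("@RIC", "@RICROOT")):
        return "equity_vol_surface"
    # Assumption: a bare code with a leading dot, such as ".SPX", is an index.
    if symbol.startswith("."):
        return "equity_vol_surface"
    # Assumption: six letters and nothing else is an ISO currency pair.
    if re.fullmatch(r"[A-Z]{6}", symbol):
        return "fx_vol_surface"
    raise ValueError(f"Unrecognized underlying format: {underlying!r}")


print(select_vol_surface_tool("ES@RICROOT"))  # equity_vol_surface
print(select_vol_surface_tool("EURUSD"))      # fx_vol_surface
```

Raising on an unrecognized format, rather than guessing, gives a natural point to ask the user to restate the identifier.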

### 2. Generate the Volatility Surface

**For equities/indices/futures:** Call `equity_vol_surface`.

**For FX:** Call `fx_vol_surface`.

Extract at each tenor: ATM vol, 25-delta risk reversal, 25-delta butterfly.
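
If the surface provides vols by delta rather than these summary measures, both can be derived from three points on the smile. A minimal sketch, assuming vols are quoted in percentage points; `SmilePoint` and its fields are hypothetical names rather than the tools' response schema, and the sample vols are made up.

```python
from dataclasses import dataclass


@dataclass(frozen=True)
class SmilePoint:
    """Hypothetical container for one tenor of the surface (vols in percentage points)."""

    tenor: str
    atm: float
    call_25d: float
    put_25d: float

    @property
    def risk_reversal(self) -> float:
        # Skew: negative when 25-delta puts are priced above 25-delta calls.
        return self.call_25d - self.put_25d

    @property
    def butterfly(self) -> float:
        # Curvature: average wing vol in excess of ATM vol.
        return 0.5 * (self.call_25d + self.put_25d) - self.atm


# Illustrative values only, not market data.
point = SmilePoint(tenor="3M", atm=16.0, call_25d=14.5, put_25d=19.5)
print(point.risk_reversal)  # -5.0
print(point.butterfly)      # 1.0
```

This is the simple smile butterfly. FX butterflies are often quoted under the market strangle convention, so a quoted value may differ slightly from this calculation.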

### 3. Discover Option Templates

Call `option_template_list` for the underlying. Identify the available option types, expiries, and strikes.
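
The requested strike and expiry may not match an available contract exactly, so one option is to snap to the nearest one. A minimal sketch, assuming the template results have already been reshaped into a mapping from expiry date to strikes; that shape, the `nearest_contract` helper, and the sample dates and strikes are hypothetical.

```python
from datetime import date


def nearest_contract(
    available: dict[date, list[float]], target_expiry: date, target_strike: float
) -> tuple[date, float]:
    """Hypothetical helper: pick the closest expiry, then the closest strike within it."""
    expiry = min(available, key=lambda d: abs((d - target_expiry).days))
    # Strikes are chosen second because each expiry can offer a different set.
    strike = min(available[expiry], key=lambda k: abs(k - target_strike))
    return expiry, strike


# Assumed shape and illustrative values, not actual tool output.
templates = {
    date(2025, 3, 21): [95.0, 100.0, 105.0],
    date(2025, 6, 20): [90.0, 100.0, 110.0],
}
expiry, strike = nearest_contract(templates, date(2025, 6, 1), 103.0)
print(expiry, strike)  # 2025-06-20 100.0
```

For the ATM default, pass the spot or forward price as `target_strike`, and tell the user when the selected contract differs from the request.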

### 4. Price the Option

Call `option_value` with the underlying, strike, and expiry. Price the call, the put, or both, as selected in step 1.

Extract: premium, delta, gamma, vega, theta, implied vol.
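
A closed-form model offers a rough cross-check on the extracted figures. This sketch uses Black-Scholes-Merton for a European option; the model behind `option_value` is not specified here and may differ. The `bsm_greeks` helper, its parameters, and the units (vega per vol point, theta per calendar day) are assumptions.

```python
import math
from statistics import NormalDist

N = NormalDist()  # standard normal distribution


def bsm_greeks(spot, strike, years, vol, rate, carry, is_call):
    """Hypothetical cross-check. vol, rate, and carry are annualized decimals."""
    sign = 1.0 if is_call else -1.0
    sqrt_t = math.sqrt(years)
    d1 = (math.log(spot / strike) + (rate - carry + 0.5 * vol**2) * years) / (vol * sqrt_t)
    d2 = d1 - vol * sqrt_t
    disc_spot = spot * math.exp(-carry * years)     # spot discounted at the carry yield
    disc_strike = strike * math.exp(-rate * years)  # present value of the strike
    annual_theta = (
        -disc_spot * N.pdf(d1) * vol / (2 * sqrt_t)
        - sign * rate * disc_strike * N.cdf(sign * d2)
        + sign * carry * disc_spot * N.cdf(sign * d1)
    )
    return {
        "premium": sign * (disc_spot * N.cdf(sign * d1) - disc_strike * N.cdf(sign * d2)),
        "delta": sign * math.exp(-carry * years) * N.cdf(sign * d1),
        "gamma": math.exp(-carry * years) * N.pdf(d1) / (spot * vol * sqrt_t),
        "vega": disc_spot * N.pdf(d1) * sqrt_t / 100,  # assumption: per 1 vol point
        "theta": annual_theta / 365,                   # assumption: per calendar day
    }


# Illustrative inputs: 1Y ATM option, 20% vol, 5% rate, no dividend yield.
call = bsm_greeks(100.0, 100.0, 1.0, 0.20, 0.05, 0.0, is_call=True)
put = bsm_greeks(100.0, 100.0, 1.0, 0.20, 0.05, 0.0, is_call=False)
print(call, put, sep="\n")
```

Here `carry` is the dividend yield for equities and indices or the foreign interest rate for FX (Garman-Kohlhagen). American exercise or discrete dividends would move the tool's values away from this check.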

### 5. Compute Realized Volatility

Call `tscc_historical_pricing_summaries` for the underlying with `interval: "P1D"` and `tenor: "1Y"`.

Compute close-to-close realized vol over 20-day, 60-day, 90-day windows. Compare to matching implied vol tenors.
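
One way to compute both sides of the comparison is sketched here, assuming daily closes ordered oldest to newest, 252 trading days per year, and the sample standard deviation of log returns. The helper names and the linear interpolation in total variance (for windows that fall between quoted tenors) are assumptions, and the sample data is made up.

```python
import math
from bisect import bisect_left
from statistics import stdev

TRADING_DAYS = 252  # assumption: annualization factor


def realized_vol(closes: list[float], window: int) -> float:
    """Annualized close-to-close vol, in percentage points, over the last `window` returns."""
    if len(closes) < window + 1:
        raise ValueError("A window of n returns needs n + 1 closes")
    recent = closes[-(window + 1):]
    returns = [math.log(curr / prev) for prev, curr in zip(recent, recent[1:])]
    return 100 * stdev(returns) * math.sqrt(TRADING_DAYS)


def implied_at(days: int, atm_curve: dict[int, float]) -> float:
    """ATM implied vol at `days`, given a curve of {trading days: vol}."""
    tenors = sorted(atm_curve)
    # Hold vol flat outside the quoted range.
    if days <= tenors[0]:
        return atm_curve[tenors[0]]
    if days >= tenors[-1]:
        return atm_curve[tenors[-1]]
    i = bisect_left(tenors, days)
    t0, t1 = tenors[i - 1], tenors[i]
    weight = (days - t0) / (t1 - t0)
    # Assumption: total variance (vol^2 * time) is linear between tenors.
    total_var = (1 - weight) * atm_curve[t0] ** 2 * t0 + weight * atm_curve[t1] ** 2 * t1
    return math.sqrt(total_var / days)


# Synthetic prices and an illustrative 1M/3M/6M curve, not market data.
closes = [100.0 if i % 2 == 0 else 101.0 for i in range(91)]
curve = {21: 15.0, 63: 16.0, 126: 17.0}
for window in (20, 60, 90):
    print(window, round(implied_at(window, curve), 2), round(realized_vol(closes, window), 2))
```

The 90-day window sits between the 3M and 6M tenors, which is where the interpolation matters most.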

### 6. Synthesize the Report

Present: vol surface summary table, Greeks table, implied vs realized comparison, vol regime assessment, strategy recommendations.
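
The implied vs realized comparison could be rendered as a table with a rich/cheap label per window. A minimal sketch; the helper names, the column layout, and the 1 vol point neutral band are assumptions chosen for illustration, and the sample vols are made up.

```python
def vol_verdict(implied: float, realized: float, band: float = 1.0) -> str:
    """Hypothetical rule: label implied vol by its spread over realized vol."""
    spread = implied - realized
    # Assumption: spreads within +/- `band` vol points count as fair.
    if spread > band:
        return "rich"
    if spread < -band:
        return "cheap"
    return "fair"


def comparison_table(rows: list[tuple[str, float, float]]) -> str:
    """Render (window, implied, realized) rows as a markdown table."""
    lines = ["| Window | Implied | Realized | Spread | Verdict |", "|---|---|---|---|---|"]
    for window, implied, realized in rows:
        lines.append(
            f"| {window} | {implied:.1f} | {realized:.1f} "
            f"| {implied - realized:+.1f} | {vol_verdict(implied, realized)} |"
        )
    return "\n".join(lines)


# Illustrative values only, not market data.
table = comparison_table([("20d", 15.0, 11.5), ("60d", 16.0, 15.5), ("90d", 16.5, 19.0)])
print(table)
```

Implied vol looks forward while realized vol looks back, and equity index implied vol has tended to trade above realized, so a band centered on zero may over-report "rich". Comparing the spread to its own history is a reasonable refinement.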

## Output Format

Lead with the key vol finding (whether implied vol is rich or cheap vs realized). Follow with the surface summary, option pricing, and detailed comparison.
