---
description: Analyze the swap curve with government and inflation overlays to identify curve trade opportunities
argument-hint: "<currency e.g. EUR> [index e.g. ESTR]"
---

# Analyze Swap Curve

> This command uses the LSEG swap pricing, interest rate curve, and inflation curve tools. See [CONNECTORS.md](../CONNECTORS.md) for available tools.

Build and analyze the interest rate swap curve, overlay government yields and inflation breakevens, and identify curve trade opportunities.

See the **swap-curve-strategy** skill for domain knowledge on curve analysis and trade construction.

## Workflow

### 1. Gather Input

Ask the user for:
- Currency (required) — e.g., EUR, USD, GBP, CHF, JPY
- Reference rate index (optional) — e.g., ESTR, SOFR, SONIA, TONA
- Valuation date (optional, defaults to today)

### 2. Discover Swap Templates

Call `ir_swap` in list mode with the currency and optional index.

Extract: available template references, index details, conventions.

### 3. Build the Swap Curve

Call `ir_swap` in price mode for standard tenors: 2Y, 5Y, 7Y, 10Y, 20Y, 30Y.

Extract: par swap rate and DV01 at each tenor.
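
A rough sanity check on the returned par rate and DV01 can be sketched as follows. It assumes a spot-starting swap with annual fixed payments, accrual fractions of 1.0, and a single curve for both discounting and projection. It approximates DV01 with the fixed-leg PV01 (annuity times one basis point), which may differ from how `ir_swap` computes it. The function name and inputs are hypothetical.

```python
def par_rate_and_pv01(discount_factors, notional):
    """Hypothetical helper: par rate (decimal) and PV01 from annual discount factors."""
    # Assumption: annual payments with accrual fraction 1.0, so the annuity is the sum of DFs.
    annuity = sum(discount_factors)
    # Assumption: single curve, so the floating leg is worth 1 - DF(maturity) per unit notional.
    par_rate = (1.0 - discount_factors[-1]) / annuity
    # Value of one basis point on the fixed rate, used here as a proxy for DV01.
    pv01 = notional * annuity * 0.0001
    return par_rate, pv01


# Illustrative input, not market data: a flat 3% annually compounded curve out to 5Y.
dfs = [1 / 1.03 ** t for t in range(1, 6)]
par_5y, pv01_5y = par_rate_and_pv01(dfs, 10_000_000)
```

On a flat curve the par rate equals the flat rate, which makes this input a convenient check.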

### 4. Overlay the Government Curve

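Call `interest_rate_curve` for the same currency: list the available curves, then calculate the government curve.

Compute the swap spread at each tenor as the swap rate minus the government yield of the same maturity, quoted in basis points.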
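
A minimal sketch of the spread calculation, assuming both curves have been reduced to `{tenor in years: rate in percent}` dictionaries. Linear interpolation is an assumption here, used only for swap tenors that have no matching government point. The helper names and rates are hypothetical.

```python
from bisect import bisect_left


def interpolate(curve, tenor):
    """Hypothetical helper: linearly interpolated rate; refuses to extrapolate."""
    if tenor in curve:
        return curve[tenor]
    tenors = sorted(curve)
    if not tenors[0] < tenor < tenors[-1]:
        raise ValueError(f"{tenor}Y is outside the curve range")
    # Find the two curve points that bracket the requested tenor.
    i = bisect_left(tenors, tenor)
    lo, hi = tenors[i - 1], tenors[i]
    weight = (tenor - lo) / (hi - lo)
    return curve[lo] + weight * (curve[hi] - curve[lo])


def swap_spreads_bp(swap_curve, govt_curve):
    """Swap rate minus government yield; percent times 100 gives basis points."""
    return {t: (r - interpolate(govt_curve, t)) * 100 for t, r in swap_curve.items()}


# Illustrative rates, not market data. The government curve has no 7Y point.
swap = {2: 2.50, 5: 2.60, 7: 2.68, 10: 2.80}
govt = {2: 2.30, 5: 2.40, 10: 2.65}
spreads = swap_spreads_bp(swap, govt)
```

Raising an error outside the curve range avoids reporting a spread against an extrapolated yield.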

### 5. Decompose Real Rates

Call `inflation_curve` for the same currency: search for the relevant curve, then calculate it.

Compute the real swap rate at each tenor as the nominal swap rate minus the inflation breakeven of the same maturity.
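
The subtraction is the additive approximation to the Fisher relation. A minimal sketch comparing the two forms, assuming rates in percent on a comparable annual compounding basis; the function names and inputs are hypothetical.

```python
def real_rate_simple(nominal_pct, breakeven_pct):
    """Additive form: nominal minus breakeven."""
    return nominal_pct - breakeven_pct


def real_rate_fisher(nominal_pct, breakeven_pct):
    """Fisher form: (1 + nominal) / (1 + breakeven) - 1, returned in percent."""
    # Assumption: both inputs are annually compounded percentages.
    return ((1 + nominal_pct / 100) / (1 + breakeven_pct / 100) - 1) * 100


# Illustrative 10Y inputs, not market data.
simple = real_rate_simple(2.80, 2.10)
fisher = real_rate_fisher(2.80, 2.10)
```

The Fisher result equals the additive result divided by one plus the breakeven, so the gap (about 1.4 bp for these inputs) grows with both the breakeven and the size of the real rate.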

### 6. Synthesize Curve Strategy Views

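Compute curve metrics: 2s10s slope (10Y rate minus 2Y rate), 5s30s slope (30Y rate minus 5Y rate), and the 2s5s10s butterfly (the 5Y belly against the 2Y and 10Y wings).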
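
These metrics can be sketched as below, assuming par rates in percent keyed by tenor in years. The butterfly uses one common convention, twice the belly minus both wings; sign and scaling conventions vary by desk, so treat this choice as an assumption. The function name and rates are hypothetical.

```python
def curve_metrics_bp(rates):
    """Hypothetical helper: slopes and butterfly in basis points."""
    return {
        "2s10s": (rates[10] - rates[2]) * 100,
        "5s30s": (rates[30] - rates[5]) * 100,
        # Assumed convention: positive when the 5Y rate is above the average of the wings.
        "2s5s10s": (2 * rates[5] - rates[2] - rates[10]) * 100,
    }


# Illustrative par rates, not market data.
metrics = curve_metrics_bp({2: 2.50, 5: 2.60, 10: 2.80, 30: 2.95})
```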

Identify opportunities: steepener, flattener, butterfly, or swap spread trades, based on how current levels compare with historical norms.
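
One way to make the historical comparison concrete is a z-score. This sketch assumes a history of the metric is available from some other source and that levels tend to mean-revert; the z-score method, the 1.0 threshold, and all names are illustrative assumptions.

```python
from statistics import mean, stdev


def slope_signal(current_bp, history_bp, threshold=1.0):
    """Hypothetical helper: z-score of a slope and a mean-reversion trade label."""
    z = (current_bp - mean(history_bp)) / stdev(history_bp)
    # Assumption: an unusually steep curve flattens back toward its mean, and vice versa.
    if z > threshold:
        return z, "flattener"
    if z < -threshold:
        return z, "steepener"
    return z, "neutral"


# Illustrative 2s10s history in basis points, not market data.
z_score, signal = slope_signal(45.0, [20.0, 30.0, 40.0])
```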

Present: swap curve table with government overlay, curve metrics, real rate decomposition, and trade recommendations with DV01-neutral ratios.
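
DV01-neutral sizing sets the notionals so that a parallel shift in rates leaves the trade roughly flat. A minimal sketch, assuming DV01 is quoted per million of notional and that the butterfly splits the belly risk 50/50 across the wings; the function names and DV01 values are hypothetical.

```python
def hedge_notional(anchor_notional, anchor_dv01, hedge_dv01, risk_share=1.0):
    """Hypothetical helper: notional whose DV01 offsets a share of the anchor leg's DV01."""
    return anchor_notional * anchor_dv01 * risk_share / hedge_dv01


# Illustrative DV01 per million of notional, not market data.
dv01 = {2: 190.0, 5: 460.0, 10: 860.0}

# 2s10s steepener: pay fixed on 10m of 10Y, receive fixed on a DV01-matched 2Y leg.
steepener_2y = hedge_notional(10.0, dv01[10], dv01[2])

# 2s5s10s butterfly on a 20m belly; assumption: each wing carries half the belly DV01.
wing_2y = hedge_notional(20.0, dv01[5], dv01[2], risk_share=0.5)
wing_10y = hedge_notional(20.0, dv01[5], dv01[10], risk_share=0.5)
```

Because the short tenor has the smaller DV01, it needs the larger notional: about 4.5 times the 10Y notional in the steepener example.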

## Output Format

Lead with a curve shape summary and the key metrics (2s10s, butterfly). Follow with the detailed tables and a trade ideas section.
