---
description: Build a macro and rates dashboard with economic indicators, yield curves, inflation, and swap spreads
argument-hint: "<country e.g. US> [timeframe e.g. 5Y]"
---

# Macro & Rates Dashboard

> This command uses LSEG macroeconomic data, yield curves, inflation curves, swap pricing, and historical data tools. See [CONNECTORS.md](../CONNECTORS.md) for available tools.

Build a comprehensive macroeconomic and rates dashboard showing key economic indicators, the yield curve with slope analysis, real rate decomposition, and swap spread context.

See the **macro-rates-monitor** skill for domain knowledge on macro-rates analysis.

## Workflow

### 1. Gather Input

Ask the user for:
- Country (required) — e.g., US, DE, GB, JP, CH
- Timeframe for historical series (optional, default 3Y)
- Any specific indicators of interest (optional)

Map the country to its currency: US→USD, DE→EUR, GB→GBP, JP→JPY, CH→CHF.
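
A minimal sketch of the input handling, assuming the arguments arrive as one string in the `argument-hint` form and that timeframes look like `6M` or `5Y`. The `parse_args` helper is hypothetical, and CH is mapped to the Swiss franc (CHF).

```python
import re

# Country code to currency, covering the countries listed above.
COUNTRY_TO_CURRENCY = {"US": "USD", "DE": "EUR", "GB": "GBP", "JP": "JPY", "CH": "CHF"}
DEFAULT_TIMEFRAME = "3Y"


def parse_args(raw: str) -> dict:
    """Hypothetical helper: parse '<country> [timeframe]' into workflow inputs."""
    parts = raw.split()
    if not parts:
        raise ValueError("country is required")
    country = parts[0].upper()
    if country not in COUNTRY_TO_CURRENCY:
        raise ValueError(f"no currency mapping for {country}")
    # Fall back to the default when no timeframe is given.
    timeframe = parts[1].upper() if len(parts) > 1 else DEFAULT_TIMEFRAME
    # Assumption: a timeframe is a number followed by M (months) or Y (years).
    if not re.fullmatch(r"\d+[MY]", timeframe):
        raise ValueError(f"unrecognized timeframe: {timeframe}")
    return {
        "country": country,
        "currency": COUNTRY_TO_CURRENCY[country],
        "timeframe": timeframe,
    }


print(parse_args("de 5y"))  # {'country': 'DE', 'currency': 'EUR', 'timeframe': '5Y'}
```

Raising on an unmapped country is a cue to ask the user for the currency instead of guessing it.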

### 2. Pull Macro Indicators

Call `qa_macroeconomic` for key indicators:
- GDP growth (quarterly series)
- CPI/inflation (monthly series)
- Unemployment rate (monthly series)
- Central bank policy rate

Use wildcard mnemonic patterns to discover available series (e.g., `US*GDP*`, `US*CPI*`).

### 3. Get the Yield Curve

Call `interest_rate_curve` in two steps: list the available curves, then calculate the country's government curve.

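Extract yields at standard tenors. Compute the 2s10s (10Y minus 2Y), 3M-10Y (10Y minus 3M), and 5s30s (30Y minus 5Y) slopes in basis points, then classify the curve shape (e.g., normal, flat, inverted, humped).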
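
One way to sketch the slope arithmetic, assuming yields are quoted in percent and keyed by tenor. The function names, the 25 bp band, the classification rule, and the sample yields are all illustrative assumptions.

```python
def slope_bp(curve: dict, short: str, long: str) -> float:
    """Long-tenor yield minus short-tenor yield, in basis points (inputs in percent)."""
    return round((curve[long] - curve[short]) * 100, 1)


def curve_slopes(curve: dict) -> dict:
    return {
        "2s10s": slope_bp(curve, "2Y", "10Y"),
        "3M-10Y": slope_bp(curve, "3M", "10Y"),
        "5s30s": slope_bp(curve, "5Y", "30Y"),
    }


def classify_shape(curve: dict, band_bp: float = 25.0) -> str:
    """Assumed rule: the 25 bp band is a placeholder threshold, not a market standard."""
    # Humped: the 5Y point sits above both the 2Y and 10Y by more than the band.
    hump_bp = (curve["5Y"] - max(curve["2Y"], curve["10Y"])) * 100
    if hump_bp > band_bp:
        return "humped"
    slope = slope_bp(curve, "2Y", "10Y")
    if slope > band_bp:
        return "normal"
    if slope < -band_bp:
        return "inverted"
    return "flat"


# Made-up yields for illustration only.
sample_curve = {"3M": 4.00, "2Y": 3.50, "5Y": 3.75, "10Y": 4.25, "30Y": 4.50}
print(curve_slopes(sample_curve))  # {'2s10s': 75.0, '3M-10Y': 25.0, '5s30s': 75.0}
print(classify_shape(sample_curve))  # normal
```

The three slopes can disagree in sign, so report all of them alongside the single shape label.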

### 4. Decompose Real Rates

Call `inflation_curve` in two steps: search for the currency's curve, then calculate it.

Compute real rate = nominal yield minus breakeven inflation at key tenors, using the same tenor on both curves. Assess whether real rates are accommodative or restrictive.
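
A minimal sketch of the decomposition, assuming both curves are in percent and keyed by tenor. Judging the stance against a neutral real rate is an assumption added here; the function names, the 1.0% neutral level, and the sample inputs are hypothetical.

```python
def real_rates(nominal: dict, breakeven: dict) -> dict:
    """Nominal yield minus breakeven inflation, for tenors present on both curves."""
    return {t: round(nominal[t] - breakeven[t], 2) for t in nominal if t in breakeven}


def stance(real_rate: float, neutral: float) -> str:
    """Assumed rule: compare the real rate with a caller-supplied neutral real rate."""
    if real_rate > neutral:
        return "restrictive"
    if real_rate < neutral:
        return "accommodative"
    return "neutral"


# Made-up inputs for illustration only.
nominal = {"2Y": 3.50, "10Y": 4.25, "30Y": 4.50}
breakeven = {"2Y": 3.25, "10Y": 2.25}
reals = real_rates(nominal, breakeven)
print(reals)  # {'2Y': 0.25, '10Y': 2.0}
# 1.0% is a placeholder neutral level, not an estimate.
print({t: stance(r, neutral=1.0) for t, r in reals.items()})
```

The subtraction is the linear approximation of the Fisher relation. The neutral rate is unobservable, so state which level the assessment assumes.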

### 5. Swap Spread Analysis

Call `ir_swap` in two steps: list the available swaps, then price them at 2Y, 5Y, and 10Y.

Compute swap spread = swap rate minus government yield at each tenor, in basis points. Use the level and sign of the spreads to assess financial conditions.
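
A short sketch of the spread calculation, assuming both sets of rates are in percent and quoted on comparable conventions. The `swap_spreads_bp` helper and the sample rates are hypothetical.

```python
SWAP_TENORS = ("2Y", "5Y", "10Y")


def swap_spreads_bp(swap: dict, govt: dict) -> dict:
    """Swap rate minus government yield at each tenor, in basis points.

    Assumption: inputs are in percent; no day-count or compounding adjustment is made.
    """
    return {t: round((swap[t] - govt[t]) * 100, 1) for t in SWAP_TENORS}


# Made-up rates for illustration only.
swap_rates = {"2Y": 3.75, "5Y": 3.75, "10Y": 4.00}
govt_yields = {"2Y": 3.50, "5Y": 3.75, "10Y": 4.25}
print(swap_spreads_bp(swap_rates, govt_yields))  # {'2Y': 25.0, '5Y': 0.0, '10Y': -25.0}
```

A negative spread means the government yield is above the swap rate at that tenor.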

### 6. Historical Yield Context

Call `tscc_historical_pricing_summaries` for the benchmark yield RIC over the user's timeframe.

Assess where the current yield sits within its historical range and which direction it is trending.
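
One possible sketch of this assessment, assuming the history is a list of yields in percent ordered oldest to newest. Measuring trend as the change over a lookback window is an assumption, as are the function name, the 10 bp threshold, and the sample series.

```python
def historical_context(series: list, lookback: int, threshold_bp: float = 10.0) -> dict:
    """Locate the latest yield in its range and label the recent trend."""
    if len(series) <= lookback:
        raise ValueError("series is shorter than the lookback window")
    low, high, current = min(series), max(series), series[-1]
    # 0 means at the period low, 100 at the period high; 50 if the series is constant.
    range_pct = 50.0 if high == low else (current - low) / (high - low) * 100
    # Change from `lookback` observations ago, in basis points.
    change_bp = (current - series[-1 - lookback]) * 100
    # Assumption: moves within +/- threshold_bp count as sideways.
    if change_bp > threshold_bp:
        trend = "rising"
    elif change_bp < -threshold_bp:
        trend = "falling"
    else:
        trend = "sideways"
    return {
        "low": low,
        "high": high,
        "current": current,
        "range_pct": round(range_pct, 1),
        "change_bp": round(change_bp, 1),
        "trend": trend,
    }


# Made-up yields for illustration only.
history = [3.0, 3.5, 4.0, 5.0, 4.5]
context = historical_context(history, lookback=3)
print(context["range_pct"], context["trend"])  # 75.0 rising
```

The trend label depends on the window: the same series reads as falling with `lookback=1`, so state the window in the dashboard.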

### 7. Synthesize the Dashboard

Present:
- Macro summary table
- Yield curve with slope metrics
- Real rate decomposition
- Swap spread table
- Historical context
- Overall macro-rates assessment (2-3 sentences)

## Output Format

Present as a dashboard with clearly labeled sections. Lead with the overall macro assessment, then detail each component.
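
A minimal sketch of this layout, assuming the dashboard is rendered as Markdown. The helper names, section titles, fallback text, and sample values are hypothetical.

```python
# Assumed section titles, following the components listed in step 7.
SECTION_ORDER = [
    "Macro Summary",
    "Yield Curve",
    "Real Rates",
    "Swap Spreads",
    "Historical Context",
]


def md_table(headers: list, rows: list) -> str:
    """Render a header row, a separator row, and data rows as a Markdown table."""
    lines = ["| " + " | ".join(headers) + " |", "|" + "---|" * len(headers)]
    lines += ["| " + " | ".join(str(cell) for cell in row) + " |" for row in rows]
    return "\n".join(lines)


def render_dashboard(country: str, assessment: str, sections: dict) -> str:
    """Put the overall assessment first, then each component in a fixed order."""
    parts = [
        f"# {country} Macro & Rates Dashboard",
        f"## Overall Assessment\n\n{assessment}",
    ]
    for title in SECTION_ORDER:
        # Keep the heading and flag the gap when a component has no data.
        body = sections.get(title, "Data unavailable.")
        parts.append(f"## {title}\n\n{body}")
    return "\n\n".join(parts)


# Made-up values for illustration only.
spread_table = md_table(["Tenor", "Spread (bp)"], [["2Y", 25.0], ["10Y", -25.0]])
dashboard = render_dashboard("US", "Placeholder assessment.", {"Swap Spreads": spread_table})
print(dashboard)
```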
