---
description: Generate a comprehensive equity research snapshot with consensus estimates, fundamentals, and price performance
argument-hint: "<ticker e.g. AAPL> [period e.g. FY2024-FY2026]"
---

# Research Equity

> This command uses LSEG quantitative analytics, historical pricing, and macroeconomic data tools. See [CONNECTORS.md](../CONNECTORS.md) for available tools.

Generate a comprehensive equity research snapshot combining analyst consensus estimates, historical financials, price performance, and macroeconomic context.

See the **equity-research** skill for domain knowledge on fundamental analysis and estimate interpretation.

## Workflow

### 1. Gather Input

Ask the user for:
- Ticker symbol (required, in IBES ticker format, e.g., AAPL, MSFT, VOD)
- Forward period of interest (optional, default: next 2 fiscal years)
- Any specific focus areas (e.g., earnings, revenue, dividends)
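
If the ticker and period arrive as command arguments, they could be parsed along these lines. This is a minimal sketch, assuming the `<ticker> [FYyyyy-FYyyyy]` shape from the argument hint; `parse_arguments`, `ARG_PATTERN`, and the upper-casing of the ticker are hypothetical choices.

```python
import re
from typing import Optional, Tuple

# Assumed argument shape: "<ticker> [FYyyyy-FYyyyy]".
ARG_PATTERN = re.compile(r"(\S+)(?:\s+FY(\d{4})-FY(\d{4}))?", re.IGNORECASE)


def parse_arguments(raw: str) -> Tuple[str, Optional[Tuple[int, int]]]:
    """Hypothetical helper: return (ticker, (start_year, end_year) or None)."""
    match = ARG_PATTERN.fullmatch(raw.strip())
    if match is None:
        raise ValueError("expected '<ticker> [FYyyyy-FYyyyy]'")
    ticker, start, end = match.groups()
    # None signals the default period (the next 2 fiscal years).
    period = (int(start), int(end)) if start else None
    return ticker.upper(), period


print(parse_arguments("AAPL FY2024-FY2026"))  # ('AAPL', (2024, 2026))
print(parse_arguments("msft"))  # ('MSFT', None)
```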

### 2. Gather Consensus Estimates

Call `qa_ibes_consensus` with the ticker for FY1 and FY2 estimates.
- Measures: EPS, Revenue, EBITDA, DPS
- Period type: "A" (annual)

Extract: mean and median estimates, analyst count, high/low range, dispersion.

### 3. Pull Historical Fundamentals

Call `qa_company_fundamentals` for the last 3-5 fiscal years.

Extract: revenue growth, margin trends, leverage, earnings trajectory.
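
These trends could be derived from annual figures as in this minimal sketch. It assumes EBITDA margin as the margin measure and net debt / EBITDA as the leverage measure; `FiscalYear`, its fields, `derive_trends`, and the sample values are hypothetical and do not describe the tool's response format.

```python
from dataclasses import dataclass
from typing import Dict, List, Optional


@dataclass
class FiscalYear:
    """Hypothetical record for one fiscal year."""
    revenue: float
    ebitda: float
    net_debt: float
    eps: float


def growth(previous: float, current: float) -> float:
    # abs() keeps the sign meaningful when the prior value is negative.
    return (current - previous) / abs(previous)


def derive_trends(years: List[FiscalYear]) -> List[Dict[str, Optional[float]]]:
    """Return one row of ratios per year; `years` is ordered oldest first."""
    rows = []
    for index, year in enumerate(years):
        prior = years[index - 1] if index > 0 else None
        rows.append({
            # The first year has no prior period, so its growth rates are None.
            "revenue_growth": growth(prior.revenue, year.revenue) if prior else None,
            "eps_growth": growth(prior.eps, year.eps) if prior else None,
            "ebitda_margin": year.ebitda / year.revenue,  # assumed margin measure
            "leverage": year.net_debt / year.ebitda,  # assumed leverage measure
        })
    return rows


# Made-up figures, not real data.
trends = derive_trends([
    FiscalYear(revenue=100, ebitda=20, net_debt=50, eps=1.00),
    FiscalYear(revenue=110, ebitda=22, net_debt=44, eps=1.10),
    FiscalYear(revenue=132, ebitda=33, net_debt=33, eps=1.65),
])
print([row["leverage"] for row in trends])  # [2.5, 2.0, 1.0]
```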

### 4. Assess Price Performance

Call `qa_historical_equity_price` for 1Y history.

Compute: YTD return, 1Y return, 52-week range, beta.
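
A minimal sketch of these calculations, assuming closing prices ordered oldest first and a benchmark series aligned to the same dates. It measures price return only (no dividends), takes the 52-week range from closes, and estimates beta as covariance with the benchmark over benchmark variance. The function names and sample values are hypothetical.

```python
from datetime import date
from statistics import mean
from typing import Dict, List, Optional, Tuple


def simple_returns(closes: List[float]) -> List[float]:
    """Period-over-period returns; one element shorter than the input."""
    return [curr / prev - 1 for prev, curr in zip(closes, closes[1:])]


def beta(stock: List[float], benchmark: List[float]) -> float:
    """Covariance over variance; the shared 1/(n-1) factor cancels out."""
    rs, rb = simple_returns(stock), simple_returns(benchmark)
    mean_s, mean_b = mean(rs), mean(rb)
    covariance = sum((s - mean_s) * (b - mean_b) for s, b in zip(rs, rb))
    variance = sum((b - mean_b) ** 2 for b in rb)
    return covariance / variance


def performance(
    prices: List[Tuple[date, float]], benchmark: List[float]
) -> Dict[str, Optional[float]]:
    """Hypothetical helper: `prices` is assumed to span one year."""
    closes = [close for _, close in prices]
    last_date, last_close = prices[-1]
    # YTD is measured from the final close before the current calendar year.
    earlier = [close for day, close in prices if day.year < last_date.year]
    return {
        "ytd_return": last_close / earlier[-1] - 1 if earlier else None,
        "one_year_return": last_close / closes[0] - 1,
        "low_52w": min(closes),
        "high_52w": max(closes),
        "beta": beta(closes, benchmark),
    }


# Made-up series in which the stock moves twice as much as the benchmark.
result = performance(
    [
        (date(2024, 6, 28), 100.0),
        (date(2024, 12, 31), 110.0),
        (date(2025, 3, 31), 99.0),
        (date(2025, 6, 27), 108.9),
    ],
    benchmark=[100.0, 105.0, 99.75, 104.7375],
)
print(round(result["beta"], 2))  # 2.0
```

Beta depends on the benchmark and return frequency, so it helps to state both in the note.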

### 5. Recent Price Action Detail

Call `tscc_historical_pricing_summaries` with `interval: "P1D"`, `tenor: "3M"`.

Extract: daily OHLCV, volume trends, recent momentum.
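
Momentum and volume trend could be quantified as in this minimal sketch, assuming daily closes and volumes ordered oldest first. It treats momentum as the return over a lookback window and volume trend as recent average volume relative to the earlier average; the function names, the 20-day defaults, and the sample values are hypothetical.

```python
from statistics import mean
from typing import List


def momentum(closes: List[float], lookback: int = 20) -> float:
    """Return over the last `lookback` sessions (20 is an assumed default)."""
    return closes[-1] / closes[-1 - lookback] - 1


def volume_ratio(volumes: List[float], recent: int = 20) -> float:
    """Average volume of the last `recent` sessions versus all earlier ones.

    A value above 1 indicates rising activity.
    """
    return mean(volumes[-recent:]) / mean(volumes[:-recent])


# Made-up series with shortened windows, not real data.
closes = [50.0, 51.0, 52.0, 53.0, 54.0, 55.0]
volumes = [100.0, 100.0, 100.0, 100.0, 150.0, 150.0]
print(f"{momentum(closes, lookback=5):.1%}")  # 10.0%
print(volume_ratio(volumes, recent=2))  # 1.5
```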

### 6. Macro Context

Call `qa_macroeconomic` for GDP, CPI, and policy rate in the company's primary market.

Summarize: whether the economic environment is a tailwind or a headwind for the company's sector.
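
One way to get a first-pass reading is to score the direction of each indicator. This is a rough heuristic, assuming equal weights and that faster growth, falling inflation, and (for most sectors) falling rates are supportive; `macro_stance`, its parameters, and the sample values are hypothetical.

```python
def sign(value: float) -> int:
    """Return 1, 0, or -1 according to the sign of `value`."""
    return (value > 0) - (value < 0)


def macro_stance(
    gdp_growth_change: float,
    cpi_change: float,
    policy_rate_change: float,
    benefits_from_higher_rates: bool = False,
) -> str:
    """Hypothetical heuristic; changes are in percentage points."""
    # Assumption: rate rises hurt unless the sector is flagged as a beneficiary.
    rate_direction = 1 if benefits_from_higher_rates else -1
    score = (
        sign(gdp_growth_change)  # accelerating growth scores +1
        - sign(cpi_change)  # falling inflation scores +1
        + rate_direction * sign(policy_rate_change)
    )
    if score > 0:
        return "tailwind"
    if score < 0:
        return "headwind"
    return "neutral"


# Made-up inputs, not real data.
print(macro_stance(0.3, -0.2, -0.25))  # tailwind
print(macro_stance(-0.1, 0.0, 0.25))  # headwind
```

The score ignores magnitudes, so treat it as a starting point for the written summary.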

### 7. Synthesize the Report

Present: consensus estimates table, historical financials summary, valuation metrics (forward P/E = latest price / consensus forward EPS), price performance, macro backdrop, and investment thesis summary.
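
A minimal sketch of the forward P/E calculation, assuming price and EPS share the same currency and unit, and that the multiple is reported as not meaningful when EPS is zero or negative. `forward_pe` and the sample values are hypothetical.

```python
from typing import Optional


def forward_pe(price: float, consensus_eps: float) -> Optional[float]:
    """Hypothetical helper: price divided by consensus EPS for a forward year."""
    # Assumption: None stands for "not meaningful" when EPS is not positive.
    if consensus_eps <= 0:
        return None
    return price / consensus_eps


# Made-up price and consensus EPS, not real data.
multiples = {
    period: forward_pe(140.0, eps)
    for period, eps in {"FY1": 7.0, "FY2": 8.0}.items()
}
print(multiples)  # {'FY1': 20.0, 'FY2': 17.5}
```

Check units before dividing: a share can be quoted in a minor unit (e.g., pence) or in a different currency from its estimates.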

## Output Format

Present as a structured research note. Lead with the investment thesis summary (1-2 sentences), then follow with the supporting sections, using tables for the data.
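
The layout could be assembled as in this minimal sketch, assuming markdown output with one table per section. `markdown_table`, `render_note`, the heading text, and the placeholder values are hypothetical.

```python
from typing import Dict, List, Tuple

# Hypothetical alias: (column headers, data rows).
Table = Tuple[List[str], List[List[str]]]


def markdown_table(headers: List[str], rows: List[List[str]]) -> str:
    """Render a header row, a separator row, and the data rows."""
    lines = [headers, ["---"] * len(headers), *rows]
    return "\n".join("| " + " | ".join(cells) + " |" for cells in lines)


def render_note(ticker: str, thesis: str, sections: Dict[str, Table]) -> str:
    """Place the thesis first, then one titled table per section."""
    parts = [f"# {ticker} Research Note", thesis]
    for title, (headers, rows) in sections.items():
        parts += [f"## {title}", markdown_table(headers, rows)]
    return "\n\n".join(parts)


# Placeholder content, not real data.
note = render_note(
    "TICKER",
    "One to two sentence investment thesis.",
    {"Consensus Estimates": (["Measure", "FY1", "FY2"], [["EPS", "7.00", "8.00"]])},
)
print(note)
```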
