---
description: Review a fixed income portfolio with pricing, reference data, cashflows, and scenario analysis
argument-hint: "<ISIN1,ISIN2,...> [scenario e.g. +100bp]"
---

# Review Fixed Income Portfolio

> This command uses LSEG bond pricing, YieldBook analytics, and yield curve tools. See [CONNECTORS.md](../CONNECTORS.md) for available tools.

Produce a consolidated risk and return report for a fixed income portfolio by pricing all holdings, enriching them with reference data, projecting cashflows, and stress-testing the portfolio under rate scenarios.

See the **fixed-income-portfolio** skill for domain knowledge on portfolio analytics and scenario analysis.

## Workflow

### 1. Gather Portfolio Holdings

Ask the user for:
- Bond identifiers (required): comma-separated ISINs, CUSIPs, or RICs
- Position sizes or weights (optional, defaults to equal weight)
- Specific scenario to test (optional, e.g., "+100bp"; defaults to the standard grid in step 5)
- Valuation date (optional, defaults to today)
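
A minimal sketch of how these defaults could be applied, assuming long-only (positive) weights and a scenario written as a single shift such as "+100bp". The `parse_request` helper and the `BOND_A`/`BOND_B` identifiers are hypothetical, not part of any LSEG tool.

```python
import re
from datetime import date

# Standard grid of rate shifts from step 5, in basis points.
STANDARD_GRID_BP = [-200, -100, -50, 0, 50, 100, 200]


def parse_request(ids, weights=None, scenario=None, valuation_date=None):
    """Hypothetical helper: normalize user inputs and fill in the defaults."""
    identifiers = [s.strip() for s in ids.split(",") if s.strip()]
    if not identifiers:
        raise ValueError("at least one bond identifier is required")
    if len(set(identifiers)) != len(identifiers):
        raise ValueError("duplicate bond identifiers")

    if weights is None:
        weights = [1.0] * len(identifiers)  # default: equal weight
    if len(weights) != len(identifiers):
        raise ValueError("expected one weight per identifier")
    total = sum(weights)  # assumption: long-only, so the total is positive

    if scenario is None:
        shifts = list(STANDARD_GRID_BP)
    else:
        # Assumption: a scenario is one signed shift in whole basis points.
        match = re.fullmatch(r"([+-]?\d+)\s*bp", scenario.strip())
        if match is None:
            raise ValueError(f"unrecognized scenario: {scenario!r}")
        shifts = [int(match.group(1))]

    return {
        "weights": {i: w / total for i, w in zip(identifiers, weights)},
        "shifts_bp": shifts,
        "valuation_date": valuation_date or date.today(),
    }


# Placeholder identifiers, not real ISINs.
request = parse_request("BOND_A, BOND_B", scenario="+100bp")
print(request["weights"], request["shifts_bp"])  # {'BOND_A': 0.5, 'BOND_B': 0.5} [100]
```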

### 2. Price All Bonds

Call `bond_price` with all identifiers.

Extract per bond: clean/dirty price, yield, duration, convexity, DV01, currency.

Aggregate to the portfolio level: weighted-average yield, weighted-average duration, total DV01, and total market value.
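
One way to compute these aggregates, assuming market-value weights, a single currency, and dirty price and DV01 quoted per 100 of face value. The field names and numbers are made up for illustration and are not the `bond_price` response schema; check the units the tool actually returns.

```python
def aggregate(bonds):
    """Hypothetical helper: roll per-bond analytics up to the portfolio level."""
    # Assumption: dirty price is per 100 face and all bonds share one currency.
    values = [b["face"] * b["dirty_price"] / 100 for b in bonds]
    total_mv = sum(values)
    return {
        "market_value": total_mv,
        # Yield and duration are averaged with market-value weights.
        "yield_pct": sum(v * b["yield_pct"] for v, b in zip(values, bonds)) / total_mv,
        "duration": sum(v * b["duration"] for v, b in zip(values, bonds)) / total_mv,
        # DV01 is a currency amount once scaled by face, so it is summed.
        "dv01": sum(b["dv01_per_100"] * b["face"] / 100 for b in bonds),
    }


# Illustrative positions with hypothetical field names.
bonds = [
    {"face": 1_000_000, "dirty_price": 101.0, "yield_pct": 4.0,
     "duration": 5.0, "dv01_per_100": 0.0505},
    {"face": 2_000_000, "dirty_price": 99.5, "yield_pct": 5.0,
     "duration": 8.0, "dv01_per_100": 0.0796},
]
summary = aggregate(bonds)
print(f"{summary['duration']:.2f} {summary['dv01']:.2f}")  # 6.99 2097.00
```

If `duration` is modified duration, total DV01 should be close to market value × duration × 0.0001, which gives a quick consistency check on units.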

### 3. Enrich with Reference Data

Call `yieldbook_bond_reference` for each bond.

Extract: security type, sector, ratings, coupon type, call features, issuer, country.

Build composition breakdowns: by sector, rating, maturity bucket, currency.
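
The breakdowns can be sketched as one grouping function, assuming shares are measured by market value already converted to a common currency. The bucket edges, field names, and holdings are assumptions for illustration, not `yieldbook_bond_reference` output.

```python
from bisect import bisect_right
from collections import defaultdict

# Assumption: these bucket edges (in years) are illustrative; lower edge is inclusive.
BUCKET_EDGES = [3, 7, 10]
BUCKET_LABELS = ["0-3y", "3-7y", "7-10y", "10y+"]


def maturity_bucket(years):
    """Hypothetical helper: map years to maturity onto a bucket label."""
    return BUCKET_LABELS[bisect_right(BUCKET_EDGES, years)]


def breakdown(holdings, key):
    """Hypothetical helper: share of total market value per group."""
    totals = defaultdict(float)
    for h in holdings:
        totals[key(h)] += h["market_value"]
    total = sum(totals.values())
    return {group: value / total for group, value in totals.items()}


# Illustrative holdings with hypothetical field names.
holdings = [
    {"sector": "Government", "rating": "AA", "years": 2.5, "currency": "USD", "market_value": 500},
    {"sector": "Corporate", "rating": "BBB", "years": 6.0, "currency": "USD", "market_value": 300},
    {"sector": "Corporate", "rating": "A", "years": 12.0, "currency": "EUR", "market_value": 200},
]
by_sector = breakdown(holdings, lambda h: h["sector"])
by_bucket = breakdown(holdings, lambda h: maturity_bucket(h["years"]))
print(by_sector)  # {'Government': 0.5, 'Corporate': 0.5}
print(by_bucket)  # {'0-3y': 0.5, '3-7y': 0.3, '10y+': 0.2}
```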

### 4. Project Cashflows

Call `yieldbook_cashflow` for each bond.

Aggregate the cashflows into a quarterly waterfall. Flag quarters with concentrated maturities.
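
A minimal sketch of the waterfall and the concentration flag, assuming cashflows are already scaled by position size and split into coupon and principal. The 25% threshold, the tuple layout, and the dates and amounts are assumptions, not `yieldbook_cashflow` output.

```python
from collections import defaultdict
from datetime import date


def quarterly_waterfall(cashflows):
    """Hypothetical helper: sum (date, coupon, principal) rows by calendar quarter."""
    buckets = defaultdict(lambda: {"coupon": 0.0, "principal": 0.0})
    for pay_date, coupon, principal in cashflows:
        quarter = f"{pay_date.year}-Q{(pay_date.month - 1) // 3 + 1}"
        buckets[quarter]["coupon"] += coupon
        buckets[quarter]["principal"] += principal
    return dict(sorted(buckets.items()))  # labels sort chronologically


def concentrated_quarters(waterfall, threshold=0.25):
    """Quarters repaying more than `threshold` of total principal (assumed cutoff)."""
    total = sum(q["principal"] for q in waterfall.values())
    return [name for name, q in waterfall.items() if q["principal"] > threshold * total]


# Illustrative position-level cashflows.
cashflows = [
    (date(2030, 1, 15), 20, 0),
    (date(2030, 3, 1), 15, 100),
    (date(2030, 6, 15), 20, 800),
    (date(2030, 9, 1), 10, 100),
]
waterfall = quarterly_waterfall(cashflows)
print(concentrated_quarters(waterfall))  # ['2030-Q2']
```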

### 5. Run Scenario Analysis

Call `yieldbook_scenario` with the scenario the user specified in step 1, or otherwise with the standard grid of rate shifts: -200bp, -100bp, -50bp, 0bp, +50bp, +100bp, +200bp.

Identify which bonds contribute most to the portfolio's gains and losses across the scenarios.
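
To show how contributors might be ranked, this sketch swaps in a second-order duration-convexity approximation for the per-bond P&L; it is not how `yieldbook_scenario` values bonds. It assumes parallel shifts, modified duration, and unscaled convexity, and the names and numbers are hypothetical.

```python
SHIFTS_BP = [-200, -100, -50, 0, 50, 100, 200]


def approx_pnl(bond, shift_bp):
    """Stand-in valuation: P&L ~ MV * (-D * dy + 0.5 * C * dy**2)."""
    dy = shift_bp / 10_000  # basis points to decimal yield change
    # Assumption: convexity is unscaled (not divided by 100).
    return bond["mv"] * (-bond["duration"] * dy + 0.5 * bond["convexity"] * dy**2)


def scenario_table(bonds, shifts_bp):
    """Hypothetical helper: total P&L and largest absolute contributor per shift."""
    table = {}
    for shift in shifts_bp:
        pnl = {name: approx_pnl(b, shift) for name, b in bonds.items()}
        table[shift] = {
            "total": sum(pnl.values()),
            "top": max(pnl, key=lambda name: abs(pnl[name])),
        }
    return table


# Illustrative positions.
bonds = {
    "BOND_A": {"mv": 1_000_000, "duration": 2.0, "convexity": 5.0},
    "BOND_B": {"mv": 1_000_000, "duration": 8.0, "convexity": 80.0},
}
table = scenario_table(bonds, SHIFTS_BP)
print(round(table[100]["total"]), table[100]["top"])  # -95750 BOND_B
```

The approximation holds cashflows fixed, so expect it to diverge from the tool's results for large shifts and for bonds with call features.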

### 6. Add Curve Context

Call `interest_rate_curve` for the portfolio's primary currency.

Compute each bond's spread to the curve. Assess the curve environment (e.g., its level and slope).
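
A minimal sketch of a simple yield spread (bond yield minus the curve yield interpolated at the bond's maturity), not a Z-spread or option-adjusted spread. It assumes linear interpolation, flat extrapolation, and matching compounding conventions; the helpers and curve points are hypothetical, not `interest_rate_curve` output.

```python
from bisect import bisect_left


def curve_yield(curve, years):
    """Hypothetical helper: interpolate a sorted list of (tenor_years, yield_pct)."""
    tenors = [tenor for tenor, _ in curve]
    # Assumption: hold the curve flat beyond its first and last tenors.
    if years <= tenors[0]:
        return curve[0][1]
    if years >= tenors[-1]:
        return curve[-1][1]
    i = bisect_left(tenors, years)
    (t0, y0), (t1, y1) = curve[i - 1], curve[i]
    return y0 + (y1 - y0) * (years - t0) / (t1 - t0)  # linear interpolation


def spread_bp(bond_yield_pct, years, curve):
    """Yield spread over the curve, in basis points."""
    return (bond_yield_pct - curve_yield(curve, years)) * 100


# Illustrative curve points.
curve = [(1, 3.0), (2, 3.2), (5, 3.6), (10, 4.0), (30, 4.4)]
slope_bp = (curve_yield(curve, 10) - curve_yield(curve, 2)) * 100  # 2y-10y slope
print(round(spread_bp(4.5, 7, curve)), round(slope_bp))  # 74 80
```

Bonds outside the primary currency are best excluded from this comparison or measured against their own currency's curve.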

### 7. Synthesize the Report

Present: portfolio summary metrics, composition breakdowns, cashflow waterfall, scenario P&L table with risk contributors, and curve exposure.

## Output Format

Lead with the portfolio summary metrics, then cover composition, cashflows, and risk analysis in separate sections.
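
One possible way to enforce that ordering, assuming a markdown report. The section titles follow step 7, while the `render_report` helper, the fallback text, and the sample values are assumptions.

```python
# Summary first, then composition, cashflows, and the risk sections.
SECTION_ORDER = [
    "Portfolio summary",
    "Composition",
    "Cashflow waterfall",
    "Scenario P&L",
    "Curve exposure",
]


def render_report(sections):
    """Hypothetical helper: join section bodies in a fixed order."""
    parts = []
    for title in SECTION_ORDER:
        # Assumption: a missing section is marked rather than silently dropped.
        body = sections.get(title, "Not available.")
        parts.append(f"## {title}\n\n{body}")
    return "\n\n".join(parts)


# Placeholder bodies, deliberately supplied out of order.
report = render_report({
    "Composition": "(breakdown tables)",
    "Portfolio summary": "(summary metrics)",
})
print(report.splitlines()[0])  # ## Portfolio summary
```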
