# S&P Global Plugin

This plugin brings S&P Global's financial data and analytics directly into your AI workflow via a set of pre-built skills. It is designed for financial professionals who want AI-assisted research, analysis, and document generation grounded in authoritative S&P Global data.

The skills are built on an open standard, the Model Context Protocol (MCP), and are designed to work across AI platforms and agent frameworks. While the plugin follows the Claude Cowork standard, all skills and the underlying data layer are platform-agnostic, and you are welcome to use them in other environments.

We recognize that every organization has unique needs. These skills are starting points for your finished products. We encourage you to adapt the prompts, outputs, and workflows to fit your firm's specific processes, templates, and data needs.

The skills in this plugin are provided as-is. Generated outputs and data are not guaranteed to be correct. **Always verify outputs generated by an LLM for correctness.**

## Skills Contained

### Tearsheets
**Requires**: [S&P Global LLM-ready API](https://www.marketplace.spglobal.com/en/solutions/kensho-llm-ready-api-%28a156fe9f-5564-4f60-a624-95d8645dc98f%29) subscription

Generates a formatted one- to two-page company tearsheet as a Word document, populated with live data from S&P Capital IQ. Supports four audience types, each optimized for a different use case:
* Equity Research: Investment thesis snapshot for buy-side/sell-side analysts
* Investment Banking / M&A: Company profile in transaction context
* Corporate Development: Acquisition target profile for internal strategic teams
* Sales / Business Development: Client meeting prep for commercial teams

**Example prompt**: "Generate a business development tearsheet for Palantir."

### Industry Transaction Summaries
**Requires**: [S&P Global LLM-ready API](https://www.marketplace.spglobal.com/en/solutions/kensho-llm-ready-api-%28a156fe9f-5564-4f60-a624-95d8645dc98f%29) subscription

Summarizes recent M&A and deal activity within a sector or for a specific company, drawing on S&P Capital IQ transaction data. Useful for market mapping, pitch preparation, and competitive intelligence.

**Example prompt**: "Summarize recent transactions in the data infrastructure space."

### Earnings Previews
**Requires**: [S&P Global LLM-ready API](https://www.marketplace.spglobal.com/en/solutions/kensho-llm-ready-api-%28a156fe9f-5564-4f60-a624-95d8645dc98f%29) subscription

Generates a structured preview of an upcoming earnings report, including consensus estimates, recent guidance, analyst sentiment, and key things to watch, all sourced from S&P Capital IQ.

**Example prompt**: "Give me an earnings preview for Salesforce."

## How to Use
The plugin and skills require access to S&P Global data through either a [Capital IQ Pro](https://www.spglobal.com/market-intelligence/en/solutions/products/sp-capital-iq-pro) or an [S&P Global LLM-ready API](https://www.marketplace.spglobal.com/en/solutions/kensho-llm-ready-api-%28a156fe9f-5564-4f60-a624-95d8645dc98f%29) subscription.

The LLM-ready API integrates with Claude and other applications via its MCP server. Follow [these steps](https://docs.kensho.com/llmreadyapi/mcp/third-party/claude) to set it up.
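
For applications other than Claude, it may help to see what an MCP client sends. MCP messages are JSON-RPC 2.0, and the minimal sketch below builds two standard requests: `tools/list` (discover what a server offers) and `tools/call` (invoke one tool). The helper `mcp_request`, the tool name `example_tool`, and its `company` argument are hypothetical and are not taken from the S&P Global server. The initialization handshake, transport, and authentication are omitted.

```python
import json
from typing import Any, Dict, Optional


def mcp_request(request_id: int, method: str,
                params: Optional[Dict[str, Any]] = None) -> str:
    """Serialize a JSON-RPC 2.0 request (hypothetical helper)."""
    message: Dict[str, Any] = {"jsonrpc": "2.0", "id": request_id, "method": method}
    if params is not None:
        message["params"] = params
    return json.dumps(message)


# Ask the server which tools it exposes.
list_tools = mcp_request(1, "tools/list")

# Assumption: "example_tool" and "company" are placeholders; use the names
# and input schema returned by tools/list instead.
call_tool = mcp_request(
    2,
    "tools/call",
    {"name": "example_tool", "arguments": {"company": "Salesforce"}},
)

print(list_tools)
print(call_tool)
```

In practice an MCP client library would normally build and send these messages for you.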

### In Cowork
You'll need a paid Claude plan (Pro, Max, Team, or Enterprise) and the Claude Desktop app for macOS or Windows.

1. Open Claude Desktop and navigate to the **Cowork** tab
1. Click **Customize with Plugins**
1. In Browse Plugins, select **Personal**
1. Click the **plus sign (+)** to add the plugin
1. Authenticate with your S&P Global credentials when prompted

Once the plugin is installed, skills activate automatically when relevant: just describe what you need in natural language. You can also invoke a specific skill explicitly by typing `/` in the chat to see the available commands.

To customize the plugin for your firm's workflows, templates, or terminology, click **Customize** while viewing the installed plugin. We encourage this; the defaults are a starting point, not a prescription.

### In Claude Desktop (individual skills)
To install individual skills in Claude Desktop without the full plugin:

1. Open **Settings**
1. Navigate to **Capabilities → Skills**
1. Click **Add**
1. Upload the skill file(s) from this repository

Skills are available immediately in your Claude Desktop sessions once uploaded. You can install one or several depending on your needs.
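
If a skill spans several files, you may need to bundle it before uploading. The sketch below assumes that each skill is a folder containing a `SKILL.md` file and that the upload dialog accepts a ZIP of that folder; check both against this repository and the dialog itself. The function `package_skill` and the folder name `example-skill` are hypothetical.

```python
import tempfile
import zipfile
from pathlib import Path


def package_skill(skill_dir: Path, out_dir: Path) -> Path:
    """Zip a skill folder, keeping the folder name at the archive root (hypothetical helper)."""
    skill_dir = skill_dir.resolve()
    # Assumption: a skill folder is identified by a SKILL.md file.
    if not (skill_dir / "SKILL.md").is_file():
        raise FileNotFoundError(f"No SKILL.md in {skill_dir}")

    archive = out_dir / f"{skill_dir.name}.zip"
    with zipfile.ZipFile(archive, "w", zipfile.ZIP_DEFLATED) as zf:
        for path in sorted(skill_dir.rglob("*")):
            if path.is_file():
                # Store paths relative to the parent so entries start with the folder name.
                zf.write(path, path.relative_to(skill_dir.parent).as_posix())
    return archive


# Demo with a throwaway folder; point skill_dir at a real skill folder instead.
with tempfile.TemporaryDirectory() as tmp:
    root = Path(tmp)
    skill = root / "example-skill"  # hypothetical skill name
    skill.mkdir()
    (skill / "SKILL.md").write_text("# Example skill\n", encoding="utf-8")
    with zipfile.ZipFile(package_skill(skill, root)) as zf:
        names = zf.namelist()

print(names)  # ['example-skill/SKILL.md']
```

Keep `out_dir` outside the skill folder so the archive does not end up including itself.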

### In Claude Code (individual skills)

Follow the instructions in the [Claude Code documentation](https://code.claude.com/docs/en/discover-plugins#add-from-github).

### Other Platforms
The skills in this repository are markdown files. Any AI platform that supports custom instructions, system prompts, or knowledge file uploads can use them. The mechanism varies by platform, but the principle is the same: load the skill content so the model has it as persistent context.

**ChatGPT**: Paste the skill content into Custom Instructions (Settings → Customize ChatGPT), upload it as a knowledge file within a Project, or add it to a Custom GPT's configuration. Custom instructions apply globally across sessions; Project-level files scope context to a specific workflow.

**Microsoft Copilot**: Paste the skill content into a custom prompt or system instruction, depending on your Copilot configuration (M365 Copilot, Copilot Studio, etc.). Enterprise deployments via Copilot Studio let you upload knowledge sources directly.

**Other platforms**: If your platform supports a system prompt or persistent instruction layer, paste the skill markdown there. If it supports file-based knowledge retrieval, upload the skill file. The skills are plain markdown, so no special formatting or tooling is required.
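
For a platform you call programmatically, loading a skill as persistent context can be sketched as follows. This assumes the platform accepts a list of `role`/`content` messages with a `system` role; some APIs take the system prompt as a separate parameter instead. The function `build_messages`, the `---` separator, and the file name `example-skill.md` are hypothetical choices for illustration.

```python
import tempfile
from pathlib import Path
from typing import Dict, Iterable, List


def build_messages(skill_paths: Iterable[Path], user_prompt: str) -> List[Dict[str, str]]:
    """Combine skill markdown into one system prompt (hypothetical helper)."""
    skills = [path.read_text(encoding="utf-8").strip() for path in skill_paths]
    # Assumption: a horizontal rule is enough to separate multiple skills.
    system_prompt = "\n\n---\n\n".join(skills)
    # Assumption: the target API uses role/content message dictionaries.
    return [
        {"role": "system", "content": system_prompt},
        {"role": "user", "content": user_prompt},
    ]


# Demo with a throwaway file; pass paths to real skill files instead.
with tempfile.TemporaryDirectory() as tmp:
    skill_file = Path(tmp) / "example-skill.md"  # hypothetical file name
    skill_file.write_text("# Example skill\n", encoding="utf-8")
    messages = build_messages([skill_file], "Give me an earnings preview for Salesforce.")

print(messages)
```

This only supplies the instructions. The model still needs access to S&P Global data, for example through the LLM-ready API's MCP server.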

## What Comes Next
We are actively building additional skills and plugins across a range of financial workflows. We'd love to hear what would be most useful to you! For general questions, feedback, or partnership inquiries, contact [commercial@kensho.com](mailto:commercial@kensho.com) or open an issue in this repository.

## License

Licensed under the Apache 2.0 License. Unless required by applicable law or agreed to in writing, software distributed under the License is distributed on an "AS IS" BASIS, WITHOUT WARRANTIES OR CONDITIONS OF ANY KIND, either express or implied. See the License for the specific language governing permissions and limitations under the License.

Copyright 2026-present Kensho Technologies, LLC. The present date is determined by the timestamp of the most recent commit in the repository.