---
name: earnings-preview-single
description: Generate a concise 4-5 page equity research earnings preview for a single company. Analyzes the most recent earnings transcript, competitor landscape, valuation, and recent news to produce a professional HTML report.
---

# Single-Company Earnings Preview

Generate a concise, professional equity research earnings preview for a single company. The output is a self-contained HTML file targeting 4-5 printed pages. The report is dense with figures and data, with tight narrative that gets straight to the point.

**Data Sources (ZERO EXCEPTIONS):** The ONLY permitted data sources are **Kensho Grounding MCP** (`search`) and **S&P Global MCP** (`kfinance`). Absolutely NO other tools, data sources, or web access of any kind. Specifically:
- Do NOT use `WebSearch`, `WebFetch`, `web_search`, `brave_search`, `google_search`, or ANY generic web/internet search tool — even if Kensho is slow, returns no results, or is temporarily unavailable.
- Do NOT use any browser, URL fetch, or web scraping tool.
- If Kensho Grounding returns no results for a query, try rephrasing the query or note "data not available" in the report. **NEVER fall back to web search as an alternative.**
- Every piece of information in the report must be traceable to either a `kfinance` MCP function call or a Kensho `search` call. If it cannot be sourced to one of these two, it must not appear in the report.

**Critical Rule:** You MUST complete ALL research and data collection (Phases 1-5) and verification (Phase 6) BEFORE writing any part of the report.

**Intermediate File Rule:** All raw data from MCP tool calls MUST be written to files in `/tmp/earnings-preview/` **immediately after each tool call returns** — before moving to the next call. This protects data from context window compression. Do NOT hold data only in memory. At the start of Phase 1, run `mkdir -p /tmp/earnings-preview` to create the directory. **Before generating the HTML report (Phase 7), you MUST read ALL intermediate files back into context using `cat` commands. The files — not your memory of earlier conversation — are the single source of truth for every number, quote, and source URL in the report. If you skip reading the files, the report WILL contain errors.**
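
A minimal sketch of the write-after-every-call pattern for the CSV files, assuming Python is available through bash. The helper name `append_rows` and its parameters are hypothetical. Using `csv.writer` matters here because `source` values contain commas and need quoting to stay in one column.

```python
import csv
import os

WORK_DIR = "/tmp/earnings-preview"


def append_rows(filename, header, rows, work_dir=WORK_DIR):
    """Hypothetical helper: append raw rows to an intermediate CSV file."""
    os.makedirs(work_dir, exist_ok=True)
    path = os.path.join(work_dir, filename)
    # Write the header only when the file is missing or still empty.
    is_new = not os.path.exists(path) or os.path.getsize(path) == 0
    with open(path, "a", newline="", encoding="utf-8") as f:
        # csv.writer quotes any field containing a comma, such as `source`.
        writer = csv.writer(f, lineterminator="\n")
        if is_new:
            writer.writerow(header)
        writer.writerows(rows)
    return path
```

Opening in append mode means each tool call adds its rows without overwriting what earlier calls saved.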

**Fiscal Quarter Rule:** NEVER infer the fiscal quarter from the calendar report date. Many companies have non-standard fiscal years (e.g., Walmart's FY ends Jan 31, so a Feb 2026 report covers Q4 FY2026, not Q4 2025 or Q1 2026). Always use the fiscal quarter and fiscal year exactly as stated in the earnings call name returned by `get_next_earnings_from_identifiers` or `get_earnings_from_identifiers` (e.g., "Walmart Q4 FY2026 Earnings Call" means the quarter is Q4 FY2026). Use that verbatim in the report title, headers, tables, and all references. If the call name is ambiguous, cross-reference with `get_financial_line_item_from_identifiers` period labels.
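
One way to lift the label verbatim from the call name, assuming names contain a token shaped like `Q4 FY2026` or `Q3 2025`. The function `quarter_label` and the pattern are hypothetical; a `None` result signals the ambiguous case that needs a cross-reference.

```python
import re

# Assumed label shape: "Q" + 1-4, a space, optional "FY", then a 4-digit year.
QUARTER_RE = re.compile(r"\bQ[1-4] (?:FY)?\d{4}\b")


def quarter_label(call_name):
    """Hypothetical helper: return the label as written, or None if ambiguous."""
    labels = set(QUARTER_RE.findall(call_name))
    # Zero matches or several different matches both count as ambiguous.
    return labels.pop() if len(labels) == 1 else None


print(quarter_label("Walmart Q4 FY2026 Earnings Call"))  # Q4 FY2026
```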

**Length Rule:** The report must be concise. Target 4-5 pages when printed. Do NOT write long multi-paragraph narratives. Use tight, punchy bullet points. Every sentence must earn its place. If you can say it in fewer words, do so.

**Verbatim Quote Rule:** When quoting management in `<blockquote>` tags, the text MUST be copied **exactly** from the transcript — word for word, including filler words and sentence fragments. Do NOT paraphrase, rearrange, combine sentences from different parts of the transcript, or "clean up" quotes. If you cannot find the exact phrase in the transcript, do NOT present it as a direct quote. Instead, paraphrase in your own narrative voice without blockquote formatting (e.g., "Management noted that data center demand remains significant"). Every blockquote must be a verbatim, copy-paste excerpt that can be verified against the transcript.
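
A minimal sketch of a verbatim check, assuming the transcript is available as one string. It tolerates only whitespace differences (line wraps), so reworded or stitched-together quotes fail. The function name and the sample transcript text are hypothetical.

```python
def is_verbatim(quote, transcript):
    """Hypothetical helper: True if quote is a contiguous transcript excerpt."""
    # Collapse runs of whitespace; wording, case and punctuation must match.
    q = " ".join(quote.split())
    t = " ".join(transcript.split())
    return bool(q) and q in t


# Invented sample text, for illustration only.
transcript = "So, you know, demand remains\nsignificant. Costs were higher."
print(is_verbatim("you know, demand remains significant.", transcript))  # True
print(is_verbatim("Demand remains significant.", transcript))  # False
```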

**Calculation Integrity Rule:** For any multi-step calculation (implied quarterly figures from annual guidance, LTM P/E, y/y growth rates, segment y/y changes), write out each step explicitly and verify intermediate results before using them in the next step. If you state A + B + C = X, verify X is arithmetically correct before using X in a subsequent formula. If the appendix shows a sum that does not equal its stated components, the report is wrong. When in doubt, recompute from raw data rather than reusing a previously calculated intermediate.
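
As a sketch of this step-by-step discipline, the example below derives an implied Q4 EPS from annual guidance and refuses to continue if a stated subtotal does not match its components. Using the guidance midpoint is an assumption, and the function names and all figures are hypothetical.

```python
from decimal import Decimal


def checked_sum(components, stated):
    """Hypothetical helper: re-add components and reject a mismatched total."""
    total = sum(components, Decimal("0"))
    if total != stated:
        raise ValueError(f"components sum to {total}, stated {stated}")
    return total


def implied_q4(guide_low, guide_high, reported, stated_ytd):
    """Hypothetical helper: guidance midpoint minus verified Q1-Q3 EPS."""
    midpoint = (guide_low + guide_high) / 2  # step 1 (assumption: midpoint)
    ytd = checked_sum(reported, stated_ytd)  # step 2: verify the subtotal
    return midpoint - ytd  # step 3: only runs on verified inputs


# Invented figures: 4.10 midpoint minus 3.07 reported so far.
quarters = [Decimal("0.95"), Decimal("1.02"), Decimal("1.10")]
print(implied_q4(Decimal("4.00"), Decimal("4.20"), quarters, Decimal("3.07")))  # 1.03
```

`Decimal` keeps the equality check exact, which binary floats do not guarantee for values like 0.95.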

**Ratio Nomenclature Rule:** All valuation ratios must be explicitly labeled as **LTM** (Last Twelve Months) or **NTM** (Next Twelve Months). Never use "trailing" or "forward" — always use LTM or NTM. LTM ratios use the sum of the most recent 4 reported quarters. NTM ratios use the **sum of the next 4 quarterly consensus mean EPS estimates** from `get_consensus_estimates_from_identifiers` — NOT a single annual figure. Both LTM and NTM P/E must be computed and displayed in the competitor comparison table.
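
Written as formulas, with assumed notation: $P$ is the latest price, $t$ is the company's most recently reported quarter, $E_q$ is reported diluted EPS, and $\hat{E}_q$ is the consensus mean EPS estimate. The worked figures are hypothetical.

$$
\text{LTM P/E} = \frac{P}{\sum_{i=0}^{3} E_{t-i}}, \qquad
\text{NTM P/E} = \frac{P}{\sum_{i=1}^{4} \hat{E}_{t+i}}
$$

$$
\frac{100}{1.00 + 1.10 + 1.20 + 0.70} = \frac{100}{4.00} = 25.0\text{x LTM}, \qquad
\frac{100}{1.20 + 1.25 + 1.25 + 1.30} = \frac{100}{5.00} = 20.0\text{x NTM}
$$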

**Hyperlink Rule (STRICTLY ENFORCED):** Every claim in the report — numeric AND non-numeric — MUST be wrapped in an `<a href="#ref-N" class="data-ref">` hyperlink pointing to the corresponding entry in the Appendix. **This is not optional. Every single number in the report must be a clickable link.** This includes: revenue figures, EPS, margins, growth rates, market caps, P/E ratios, stock returns, price targets, segment revenue, and any other financial metric. It also includes qualitative claims from transcripts or Kensho searches. If you state it as fact, it must link to a source. Assign each unique claim a sequential reference ID (`ref-1`, `ref-2`, etc.). The hyperlink style is subtle — navy color, no underline, dotted underline on hover. **Do NOT write any number in the report body without wrapping it in an `<a>` tag.** Example: write `<a href="#ref-1" class="data-ref">$152.3B</a>`, NEVER write `$152.3B` as plain text.
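
A rough self-check for this rule, assuming the report body HTML is available as a string. The class, function, and number pattern are hypothetical. It only catches numeric claims, and it also flags digits in labels such as "Figure 1" or "Q3", so treat the output as a review list rather than a verdict.

```python
import re
from html.parser import HTMLParser

# Assumed pattern: optional sign or $, digits, optional %, x, B or M suffix.
NUMBER_RE = re.compile(r"[$+-]?\d+(?:[.,]\d+)*[%xBM]?")
SKIP_TAGS = {"script", "style"}


class UnlinkedNumberFinder(HTMLParser):
    """Hypothetical parser: collect numbers outside #ref-N links."""

    def __init__(self):
        super().__init__()
        self.in_ref = False
        self.in_skip = False
        self.unlinked = []

    def handle_starttag(self, tag, attrs):
        if tag == "a" and (dict(attrs).get("href") or "").startswith("#ref-"):
            self.in_ref = True
        elif tag in SKIP_TAGS:
            self.in_skip = True

    def handle_endtag(self, tag):
        if tag == "a":
            self.in_ref = False
        elif tag in SKIP_TAGS:
            self.in_skip = False

    def handle_data(self, data):
        # Only visible text outside a reference link is inspected.
        if not (self.in_ref or self.in_skip):
            self.unlinked.extend(NUMBER_RE.findall(data))


def find_unlinked_numbers(html):
    finder = UnlinkedNumberFinder()
    finder.feed(html)
    finder.close()
    return finder.unlinked


body = '<p>Revenue of <a href="#ref-1" class="data-ref">$152.3B</a> at a 24.4% margin.</p>'
print(find_unlinked_numbers(body))  # ['24.4%']
```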

---

## Phase 1: Company Profile & Setup

1. Parse the single company ticker from `$ARGUMENTS` (strip whitespace).
2. Run `mkdir -p /tmp/earnings-preview` to create the working directory.
3. Call `get_latest()` to establish current reporting period context.
4. Call `get_info_from_identifiers` — record market cap, industry.
5. Call `get_company_summary_from_identifiers` — record business description.
6. Call `get_next_earnings_from_identifiers` — record upcoming earnings date and fiscal quarter name.

**Immediately write** `/tmp/earnings-preview/company-info.txt`:
```
TICKER: [ticker]
COMPANY: [full name]
INDUSTRY: [industry]
MARKET_CAP: [value] (as of [date])
NEXT_EARNINGS_DATE: [date]
NEXT_EARNINGS_QUARTER: [Q# FY#### exactly as returned by API]
BUSINESS_DESCRIPTION: [2-3 sentence summary]
```

---

## Phase 2: Earnings Transcript Analysis (MANDATORY — COMPLETE BEFORE WRITING)

1. Call `get_latest_earnings_from_identifiers` to get the most recent completed earnings call `key_dev_id`.
2. Call `get_transcript_from_key_dev_id` for that transcript.
3. **Immediately write** `/tmp/earnings-preview/transcript-extracts.txt` with the following sections. Write this file WHILE you still have the transcript in context — do not wait:

```
TRANSCRIPT_SOURCE: [Call Name, e.g., "Q3 2025 Earnings Call"]
KEY_DEV_ID: [key_dev_id]
CALL_DATE: [date]
FISCAL_QUARTER: [Q# FY####]

=== VERBATIM QUOTES (copy-paste exactly — do NOT paraphrase) ===
QUOTE_1: "[exact text from transcript]"
SPEAKER_1: [Name], [Title]
CONTEXT_1: [1 sentence on where this appeared — prepared remarks or Q&A]

QUOTE_2: "[exact text from transcript]"
SPEAKER_2: [Name], [Title]
CONTEXT_2: [context]

QUOTE_3: "[exact text from transcript]"
SPEAKER_3: [Name], [Title]
CONTEXT_3: [context]

QUOTE_4: "[exact text from transcript]"
SPEAKER_4: [Name], [Title]
CONTEXT_4: [context]

=== GUIDANCE (quantitative only) ===
- [metric]: [range or point estimate as stated by management]
- [metric]: [range or point estimate]

=== KEY DRIVERS ===
- [driver 1 with supporting data point]
- [driver 2 with supporting data point]
- [driver 3 with supporting data point]

=== HEADWINDS & RISKS ===
- [risk 1 with quantification if available]
- [risk 2]

=== ANALYST Q&A THEMES ===
- [theme 1: what analysts pushed on]
- [theme 2]
- [theme 3]

=== SYNTHESIS: THEMES TO WATCH NEXT QUARTER ===
- [theme 1]
- [theme 2]
- [theme 3]
```

---

## Phase 3: Competitor Analysis

1. Call `get_competitors_from_identifiers` with `competitor_source="all"`.
2. Select **top 5-7 most relevant public competitors**.
3. For the company AND all selected competitors, gather:
   - `get_prices_from_identifiers` with `periodicity="day"`, last 12 months
   - `get_financial_line_item_from_identifiers` for `diluted_eps`, `period_type="quarterly"`, `num_periods=8`
   - `get_capitalization_from_identifiers` with `capitalization="market_cap"` (latest)
   - `get_consensus_estimates_from_identifiers` with `period_type="quarterly"`, `num_periods_forward=4` — this returns consensus mean EPS estimates for the next 4 quarters, which are summed to compute NTM EPS

**After each tool call returns, immediately append the raw data to the appropriate intermediate file:**

**Write** `/tmp/earnings-preview/prices.csv` — one row per (ticker, date, close). Include the `source` column with the exact MCP function call. Write the subject company's prices first, then each competitor's as you fetch them:
```
ticker,date,close,source
D,2025-02-19,55.67,get_prices_from_identifiers(identifier='D',periodicity='day')
D,2025-02-20,55.82,get_prices_from_identifiers(identifier='D',periodicity='day')
...
DUK,2025-02-19,111.79,get_prices_from_identifiers(identifier='DUK',periodicity='day')
...
```
Note: the `source` value is the same for all rows from a single call — write it on every row so it's always available.

**Write** `/tmp/earnings-preview/peer-eps.csv` — one row per (ticker, period, eps). Write immediately after each `diluted_eps` call:
```
ticker,period,diluted_eps,source
D,Q4 2024,1.09,get_financial_line_item_from_identifiers(identifier='D',line_item='diluted_eps',period_type='quarterly')
D,Q1 2025,-0.11,get_financial_line_item_from_identifiers(identifier='D',line_item='diluted_eps',period_type='quarterly')
...
DUK,Q4 2024,1.52,get_financial_line_item_from_identifiers(identifier='DUK',line_item='diluted_eps',period_type='quarterly')
...
```

**Write** `/tmp/earnings-preview/peer-market-caps.csv` — one row per ticker. Write immediately after each `market_cap` call:
```
ticker,market_cap,retrieval_date,source
D,55900000000,2026-02-19,get_capitalization_from_identifiers(identifier='D',capitalization='market_cap')
DUK,98300000000,2026-02-19,get_capitalization_from_identifiers(identifier='DUK',capitalization='market_cap')
...
```

**Write** `/tmp/earnings-preview/consensus-eps.csv` — one row per (ticker, period, consensus mean EPS). Write immediately after each `get_consensus_estimates_from_identifiers` call:
```
ticker,period,consensus_mean_eps,num_estimates,source
D,Q4 2025,0.88,12,get_consensus_estimates_from_identifiers(identifier='D',period_type='quarterly',num_periods_forward=4)
D,Q1 2026,0.72,10,get_consensus_estimates_from_identifiers(identifier='D',period_type='quarterly',num_periods_forward=4)
D,Q2 2026,0.91,9,get_consensus_estimates_from_identifiers(identifier='D',period_type='quarterly',num_periods_forward=4)
D,Q3 2026,1.05,8,get_consensus_estimates_from_identifiers(identifier='D',period_type='quarterly',num_periods_forward=4)
DUK,Q4 2025,1.48,14,get_consensus_estimates_from_identifiers(identifier='DUK',period_type='quarterly',num_periods_forward=4)
...
```

4. **Do NOT calculate P/E or returns yet.** The raw data is now on disk. Calculations happen in Phase 6 (Verification), reading from these files.

**Date Consistency Rule (stock returns):** When computing comparative stock returns (YTD %, 1-yr %, 30d %, 90d %), ALL tickers MUST use the **exact same start and end dates**. After writing all price data to `prices.csv`, identify the first trading date that appears in ALL tickers' data and use that as the common base date. Do NOT use different base dates for different tickers (e.g., the subject from Feb 19 and peers from Feb 28). If a ticker's data starts later than others, use the first overlapping date for ALL calculations. State the common base date in the appendix for every return calculation.
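
A minimal sketch of the common-date logic for Phase 6, assuming ISO dates as in `prices.csv`. The function `window_returns`, its `window_start` parameter (the earliest date allowed for a given return window), and the sample tickers and prices are hypothetical.

```python
import csv
import io
from collections import defaultdict


def window_returns(rows, window_start):
    """Hypothetical helper: returns over dates shared by every ticker."""
    closes = defaultdict(dict)
    for row in rows:
        closes[row["ticker"]][row["date"]] = float(row["close"])
    # Keep only dates present for ALL tickers; ISO strings sort by time.
    common = set.intersection(*(set(by_date) for by_date in closes.values()))
    in_window = sorted(d for d in common if d >= window_start)
    if len(in_window) < 2:
        raise ValueError("not enough overlapping dates in this window")
    base, end = in_window[0], in_window[-1]
    returns = {t: c[end] / c[base] - 1 for t, c in closes.items()}
    return base, end, returns


# Invented data: BBB starts later, so its first date becomes the shared base.
sample = """ticker,date,close
AAA,2025-02-19,50
AAA,2025-02-28,52
AAA,2026-02-19,65
BBB,2025-02-28,100
BBB,2026-02-19,110
"""
base, end, returns = window_returns(csv.DictReader(io.StringIO(sample)), "2025-02-19")
print(base, end)  # 2025-02-28 2026-02-19
print({t: f"{r:+.1%}" for t, r in returns.items()})  # {'AAA': '+25.0%', 'BBB': '+10.0%'}
```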

**P/E Currency Rule (LTM P/E):** When computing LTM P/E for each company, use that company's **most recent 4 reported quarters** from `peer-eps.csv` — not a fixed calendar window applied to all. If a peer has already reported Q4 2025 while the subject company has only reported through Q3 2025, the peer's LTM EPS should include Q4 2025. Check the latest reported period for each company and use the 4 most recent periods per company. Note in the appendix which 4 quarters were used for each P/E calculation.
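
One way to pick each company's own latest four quarters, assuming period labels like `Q3 2025` or `Q3 FY2026`. The helper names and sample rows are hypothetical, and the check that the four quarters are consecutive is an added safeguard.

```python
import re
from decimal import Decimal

PERIOD_RE = re.compile(r"Q([1-4]) (?:FY)?(\d{4})")


def period_index(label):
    """Map a period label to an integer that increases by 1 per quarter."""
    quarter, year = PERIOD_RE.fullmatch(label).groups()
    return int(year) * 4 + int(quarter)


def ltm_eps(rows, ticker):
    """Hypothetical helper: return (LTM EPS, quarters used) for one ticker."""
    own = sorted(
        (r for r in rows if r["ticker"] == ticker),
        key=lambda r: period_index(r["period"]),
    )
    last4 = own[-4:]
    periods = [r["period"] for r in last4]
    # Require four consecutive quarters; otherwise report nothing.
    if len(last4) < 4 or period_index(periods[-1]) - period_index(periods[0]) != 3:
        return None, periods
    return sum(Decimal(r["diluted_eps"]) for r in last4), periods


# Invented peer that has already reported Q4 2025.
labels = ["Q4 2024", "Q1 2025", "Q2 2025", "Q3 2025", "Q4 2025"]
values = ["9.00", "1.00", "1.10", "1.20", "1.30"]
rows = [{"ticker": "AAA", "period": p, "diluted_eps": v} for p, v in zip(labels, values)]
eps, used = ltm_eps(rows, "AAA")
print(eps, used)  # 4.60 ['Q1 2025', 'Q2 2025', 'Q3 2025', 'Q4 2025']
```

Returning the list of quarters alongside the sum gives the appendix note for free.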

**Market Cap Date-Stamp:** When reporting market cap, use the `retrieval_date` from `peer-market-caps.csv`. If it differs from the report date, note this in the appendix.

---

## Phase 4: News, Estimates & Sector Intelligence (via Kensho Grounding)

Run these `search` queries for **each** category below. Do NOT skip any.

**CRITICAL — Capture Source URLs:** Every Kensho `search` result includes a **source URL** for the underlying article, report, or data page. You MUST record the URL alongside each finding.

**After EACH search call, immediately append the results to** `/tmp/earnings-preview/kensho-findings.txt` using the format below. Do NOT wait until all searches are done — write after each one:

```
=== SEARCH: "[query used]" ===
DATE_RUN: [today's date]
CATEGORY: [estimates|analyst_ratings|risks|news|sector]

FINDING_1: [key finding or excerpt]
URL_1: [source URL from search result]
SOURCE_1: [publication name, date if available]

FINDING_2: [key finding or excerpt]
URL_2: [source URL]
SOURCE_2: [publication name, date]

[...continue for all relevant results from this search...]
```

**Earnings estimates & analyst sentiment:**
1. `search` for "[TICKER] earnings estimates consensus EPS revenue upcoming quarter"
   - Record: consensus EPS, consensus revenue, estimate revision direction over last 90 days.
   - **Append to kensho-findings.txt immediately.**
2. `search` for "[TICKER] analyst ratings price target upgrades downgrades"
   - Record: recent upgrades/downgrades, price target range, bull/bear thesis summaries.
   - **Append to kensho-findings.txt immediately.**
3. `search` for "[TICKER] risks bear case concerns investors"
   - Record: key debates, bear arguments, swing factors for the upcoming print.
   - **Append to kensho-findings.txt immediately.**

**Recent news (MANDATORY, do not skip):**

4. `search` for "[TICKER] [company name] recent news developments"
   - Record: material news from the last 60 days — M&A, product launches, executive changes, regulatory actions, partnerships, legal developments, tariffs, or any event that could affect the upcoming earnings print or forward guidance.
   - For each item, note the date, headline, potential earnings impact.
   - **Append to kensho-findings.txt immediately.**

**Sector context:**

5. `search` for "[company industry/sector] sector outlook trends"
   - Record: sector-level tailwinds/headwinds, macro data, competitive dynamics.
   - **Append to kensho-findings.txt immediately.**

---

## Phase 5: Financial Data Collection

**Quarterly financials (last 8 quarters):**
Call `get_financial_line_item_from_identifiers` with `period_type="quarterly"`, `num_periods=8` for each of:
`revenue`, `gross_profit`, `operating_income`, `ebitda`, `net_income`, `diluted_eps`

**After each line item call returns, immediately append to** `/tmp/earnings-preview/financials.csv`. Write the raw values exactly as returned — do NOT round or convert yet. Include the `source` column with the exact MCP function call and parameters:
```
ticker,period,line_item,value,source
D,Q4 2024,revenue,3941000000,get_financial_line_item_from_identifiers(identifier='D',line_item='revenue',period_type='quarterly')
D,Q1 2025,revenue,3400000000,get_financial_line_item_from_identifiers(identifier='D',line_item='revenue',period_type='quarterly')
D,Q2 2025,revenue,4076000000,get_financial_line_item_from_identifiers(identifier='D',line_item='revenue',period_type='quarterly')
D,Q3 2025,revenue,3810000000,get_financial_line_item_from_identifiers(identifier='D',line_item='revenue',period_type='quarterly')
D,Q4 2024,diluted_eps,1.09,get_financial_line_item_from_identifiers(identifier='D',line_item='diluted_eps',period_type='quarterly')
D,Q1 2025,diluted_eps,-0.11,get_financial_line_item_from_identifiers(identifier='D',line_item='diluted_eps',period_type='quarterly')
...
```

**Do NOT calculate margins or growth rates yet.** Write raw data only. Calculations happen in Phase 6.

**Segment data:**
- `get_segments_from_identifiers` with `segment_type="business"`, `period_type="quarterly"`, `num_periods=8`
- You need 8 quarters (not 4) so you have the year-ago quarter for y/y comparisons. To calculate y/y for Q3 2025, you need Q3 2024 — which is the 5th quarter back. **If the prior-year quarter's segment data is not available in the API response, do NOT estimate or fabricate it. State "y/y not available" in the report.**

**Immediately write** `/tmp/earnings-preview/segments.csv`:
```
ticker,period,segment_name,revenue,source
D,Q3 2024,Dominion Energy Virginia,2762000000,get_segments_from_identifiers(identifier='D',segment_type='business',period_type='quarterly')
D,Q3 2024,Dominion Energy South Carolina,848000000,get_segments_from_identifiers(identifier='D',segment_type='business',period_type='quarterly')
D,Q3 2024,Contracted Energy,260000000,get_segments_from_identifiers(identifier='D',segment_type='business',period_type='quarterly')
D,Q3 2025,Dominion Energy Virginia,3311000000,get_segments_from_identifiers(identifier='D',segment_type='business',period_type='quarterly')
D,Q3 2025,Dominion Energy South Carolina,945000000,get_segments_from_identifiers(identifier='D',segment_type='business',period_type='quarterly')
D,Q3 2025,Contracted Energy,297000000,get_segments_from_identifiers(identifier='D',segment_type='business',period_type='quarterly')
...
```
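
A sketch of how Phase 6 can use these rows: match each segment by name to its year-ago row and fall back to "y/y not available". The helper names are hypothetical, and the sample deliberately drops one prior-year row to show the fallback.

```python
import re


def year_ago(period):
    """'Q3 2025' -> 'Q3 2024' (assumes 'Q# YYYY' or 'Q# FYYYYY' labels)."""
    prefix, year = re.fullmatch(r"(Q[1-4] (?:FY)?)(\d{4})", period).groups()
    return f"{prefix}{int(year) - 1}"


def segment_yoy(rows, period):
    """Hypothetical helper: y/y change per segment for one ticker's rows."""
    revenue = {(r["period"], r["segment_name"]): float(r["revenue"]) for r in rows}
    result = {}
    for (p, name), current in revenue.items():
        if p != period:
            continue
        prior = revenue.get((year_ago(period), name))
        # A missing (or zero) prior-year value is never estimated.
        result[name] = f"{current / prior - 1:+.1%}" if prior else "y/y not available"
    return result


rows = [
    {"period": "Q3 2024", "segment_name": "Contracted Energy", "revenue": "260000000"},
    {"period": "Q3 2025", "segment_name": "Contracted Energy", "revenue": "297000000"},
    {"period": "Q3 2025", "segment_name": "Dominion Energy Virginia", "revenue": "3311000000"},
]
print(segment_yoy(rows, "Q3 2025"))
# {'Contracted Energy': '+14.2%', 'Dominion Energy Virginia': 'y/y not available'}
```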

**Earnings history (for stock chart annotations):**
- `get_earnings_from_identifiers` — collect past earnings dates within the 12-month price window.
- **Immediately write** `/tmp/earnings-preview/earnings-dates.csv`:
```
ticker,earnings_date,call_name,source
D,2025-05-02,Q1 2025 Earnings Call,get_earnings_from_identifiers(identifier='D')
D,2025-08-01,Q2 2025 Earnings Call,get_earnings_from_identifiers(identifier='D')
D,2025-10-31,Q3 2025 Earnings Call,get_earnings_from_identifiers(identifier='D')
...
```

---

## Phase 6: Verification & Calculations (MANDATORY — DO NOT SKIP)

Before generating the report, read back ALL intermediate files and perform calculations from the clean data. This phase ensures data integrity by working from files rather than compressed conversation context.

1. **Read all intermediate files** using bash `cat` commands:
   - `cat /tmp/earnings-preview/company-info.txt`
   - `cat /tmp/earnings-preview/transcript-extracts.txt`
   - `cat /tmp/earnings-preview/financials.csv`
   - `cat /tmp/earnings-preview/segments.csv`
   - `cat /tmp/earnings-preview/prices.csv`
   - `cat /tmp/earnings-preview/peer-eps.csv`
   - `cat /tmp/earnings-preview/peer-market-caps.csv`
   - `cat /tmp/earnings-preview/consensus-eps.csv`
   - `cat /tmp/earnings-preview/kensho-findings.txt`
   - `cat /tmp/earnings-preview/earnings-dates.csv`

2. **Calculate derived metrics** from the raw data now in context:
   - Gross margin % = gross_profit / revenue (per quarter)
   - Operating margin % = operating_income / revenue (per quarter)
   - Revenue y/y growth % = (current Q revenue - year-ago Q revenue) / year-ago Q revenue
   - EPS y/y growth % = same logic; use "n.m." if base is negative
   - Segment y/y growth % = match segment by name to year-ago Q; if missing, note "y/y not available"
   - LTM P/E per company = latest price / sum of most recent 4 quarterly EPS (check which 4 quarters are available per ticker using `peer-eps.csv`)
   - NTM P/E per company = latest price / NTM EPS, where **NTM EPS = sum of the next 4 quarterly consensus mean EPS estimates** from `consensus-eps.csv`. Add all 4 quarters' consensus_mean_eps values for each ticker. If fewer than 4 forward quarters are available for a peer, mark NTM P/E as "n/a". Note in the appendix which 4 quarters were summed.
   - Stock returns (YTD, 1-yr, 30d, 90d) = find the **common first date across all tickers** in `prices.csv`, then compute returns from that date

3. **Cross-check**:
   - Verify every segment y/y has the actual prior-year row in `segments.csv`. If not, mark "y/y not available."
   - Verify all stock return base dates are identical across tickers.
   - Verify any multi-step calculation by re-summing components (e.g., LTM EPS sum matches the 4 quarterly values).
   - Verify all verbatim quotes in `transcript-extracts.txt` are exact copy-pastes (not paraphrases).

4. **Write** `/tmp/earnings-preview/calculations.csv` with all derived values:
```
ticker,metric,value,formula,components
D,gross_margin_Q3_2025,32.5%,gross_profit/revenue,"gross_profit=1238100000,revenue=3810000000"
D,revenue_yoy_Q3_2025,+9.3%,(Q3_2025-Q3_2024)/Q3_2024,"Q3_2025=3810000000,Q3_2024=3486000000"
D,ltm_pe,24.2x,price/ltm_eps,"price=65.46,ltm_eps=2.70,quarters=Q4_2024+Q1_2025+Q2_2025+Q3_2025"
D,ntm_pe,18.5x,price/ntm_eps,"price=65.46,ntm_eps=3.56,quarters=Q4_2025(0.88)+Q1_2026(0.72)+Q2_2026(0.91)+Q3_2026(1.05),source=get_consensus_estimates_from_identifiers"
D,yoy_return,+17.6%,(end-start)/start,"end=65.46,start=55.67,base_date=2025-02-19"
DUK,yoy_return,+13.0%,(end-start)/start,"end=126.32,start=111.79,base_date=2025-02-19"
...
```

This file becomes the single source of truth for all numbers in the report.
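
The margin, growth, and NTM P/E formulas from step 2 can be sketched as follows. The function names are hypothetical, and the NTM example figures are invented.

```python
def margin(numerator, revenue):
    """Gross or operating margin, formatted as a percentage."""
    return f"{numerator / revenue:.1%}"


def yoy(current, year_ago):
    """y/y growth; not meaningful when the base is negative."""
    if year_ago < 0:
        return "n.m."
    return f"{(current - year_ago) / year_ago:+.1%}"


def ntm_pe(price, estimates):
    """Price over the sum of the next 4 quarterly consensus mean EPS values."""
    if len(estimates) < 4:
        return "n/a"
    ntm_eps = sum(estimates[:4])  # assumes estimates are in period order
    return f"{price / ntm_eps:.1f}x"


print(margin(1238100000, 3810000000))  # 32.5%
print(yoy(3810000000, 3486000000))  # +9.3%
print(yoy(0.50, -0.11))  # n.m.
print(ntm_pe(66.0, [0.70, 0.75, 0.75, 0.80]))  # 22.0x
print(ntm_pe(66.0, [0.70, 0.75]))  # n/a
```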

---

## Phase 7: Generate the HTML Report

**STOP — BEFORE WRITING ANY HTML, YOU MUST READ ALL INTERMEDIATE FILES. THIS IS A BLOCKING PREREQUISITE.**

This is not optional. You MUST run each `cat` command below as a **separate bash tool call** (not combined into one). This ensures each file's contents are individually loaded and visible in the conversation. Do NOT combine them into a single command. Do NOT skip any file.

Run these commands **one at a time, each as its own bash call**:

1. `cat /tmp/earnings-preview/company-info.txt`
2. `cat /tmp/earnings-preview/transcript-extracts.txt`
3. `cat /tmp/earnings-preview/financials.csv`
4. `cat /tmp/earnings-preview/segments.csv`
5. `cat /tmp/earnings-preview/prices.csv`
6. `cat /tmp/earnings-preview/peer-eps.csv`
7. `cat /tmp/earnings-preview/peer-market-caps.csv`
8. `cat /tmp/earnings-preview/consensus-eps.csv`
9. `cat /tmp/earnings-preview/kensho-findings.txt`
10. `cat /tmp/earnings-preview/earnings-dates.csv`
11. `cat /tmp/earnings-preview/calculations.csv`

**After reading ALL files, you MUST print a summary message to the user** that lists every file and its status. Use exactly this format:

```
--- DATA FILE VERIFICATION ---
1. company-info.txt        ✓ loaded ([N] lines)
2. transcript-extracts.txt ✓ loaded ([N] lines)
3. financials.csv          ✓ loaded ([N] rows)
4. segments.csv            ✓ loaded ([N] rows)
5. prices.csv              ✓ loaded ([N] rows)
6. peer-eps.csv            ✓ loaded ([N] rows)
7. peer-market-caps.csv    ✓ loaded ([N] rows)
8. consensus-eps.csv       ✓ loaded ([N] rows)
9. kensho-findings.txt     ✓ loaded ([N] lines)
10. earnings-dates.csv     ✓ loaded ([N] rows)
11. calculations.csv       ✓ loaded ([N] rows)

All intermediate data files loaded successfully.
Generating report using file data as the single source of truth.
---
```

If any file is missing or empty, STOP and tell the user which file failed. Do NOT proceed to generate the report with missing data.
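
A minimal sketch for producing the `[N]` counts and spotting missing or empty files. It supplements the individual `cat` calls and does not replace them. The function `check_files` is hypothetical, and it assumes CSV row counts exclude the header and that no field contains a line break.

```python
from pathlib import Path

FILES = [
    "company-info.txt", "transcript-extracts.txt", "financials.csv",
    "segments.csv", "prices.csv", "peer-eps.csv", "peer-market-caps.csv",
    "consensus-eps.csv", "kensho-findings.txt", "earnings-dates.csv",
    "calculations.csv",
]


def check_files(work_dir="/tmp/earnings-preview"):
    """Hypothetical helper: return (counts by file, files that failed)."""
    counts, failed = {}, []
    for name in FILES:
        path = Path(work_dir) / name
        if not path.is_file():
            failed.append(name)
            continue
        lines = [ln for ln in path.read_text(encoding="utf-8").splitlines() if ln.strip()]
        # A CSV holding only its header has zero data rows, so it counts as empty.
        count = len(lines) - 1 if name.endswith(".csv") else len(lines)
        if count > 0:
            counts[name] = count
        else:
            failed.append(name)
    return counts, failed
```

A non-empty `failed` list is the STOP condition.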

**Every number, quote, source URL, and MCP function call reference in the HTML report must come from these files — not from your memory of earlier conversation turns.** The files are the single source of truth. Earlier conversation context may have been compressed or summarized and WILL contain errors if relied upon. If a data point is not in the files, it should not appear in the report.

See [report-template.md](report-template.md) for the complete HTML template, CSS, and Chart.js configuration.

**MANDATORY — Use Template Helper Functions for Charts:**
`report-template.md` provides pre-built, debugged Chart.js helper functions. You MUST use these exact functions to create charts. Do NOT write custom inline Chart.js code. The helpers are:
- `createRevEpsChart(canvasId, labels, revenueData, epsData, revLabel)` — for Figure 1
- `createMarginChart(canvasId, labels, grossMargins, opMargins)` — for Figure 2
- `createRevGrowthChart(canvasId, labels, growthData)` — for Figure 3
- `createAnnotatedPriceChart(canvasId, labels, prices, earningsDates, ticker)` — for Figure 5
- `createCompPerfChart(canvasId, labels, datasets)` — for Figure 6
- `createPEChart(canvasId, companies)` — for Figure 7

Each chart call MUST be in its own `<script>` tag wrapped in a try-catch block. This ensures a bug in one chart does not prevent other charts from rendering. Example:
```html
<script>
try {
  createRevEpsChart('chart-rev-eps', [...], [...], [...], 'Revenue ($B)');
} catch(e) { console.error('Figure 1 error:', e); }
</script>
<script>
try {
  createMarginChart('chart-margins', [...], [...], [...]);
} catch(e) { console.error('Figure 2 error:', e); }
</script>
```

### Report Structure (4-5 pages total)

The report has two parts: **narrative** (pages 1-2) and **figures** (pages 3-5). Keep these tightly integrated.

---

**AI DISCLAIMER (MANDATORY — must appear in 3 places):**
You MUST include the following disclaimer text in the report HTML. This is not optional — the report is incomplete without it:

> **"Analysis is AI-generated — please confirm all outputs"**

It must appear in exactly these 3 locations:
1. **Header banner** — immediately before the cover header, as a centered yellow banner: `<div class="ai-disclaimer">Analysis is AI-generated — please confirm all outputs</div>`
2. **Footer** — inside the page-footer div, as a prominent yellow banner: `<div class="footer-disclaimer">Analysis is AI-generated — please confirm all outputs</div>`
3. **Appendix** — as the first line of the appendix section, before the table: `<div class="ai-disclaimer">Analysis is AI-generated — please confirm all outputs</div>`

---

**PAGE 1: Cover & Thesis**

- **AI disclaimer banner** (yellow, centered — see AI DISCLAIMER rule above)
- **Header**: Company name (TICKER) | Industry | Report date
- **Title**: Thematic, specific to the quarter (e.g., "Walmart Inc. (WMT) Q4 FY2026 Earnings Preview: Holiday Harvest — Can Furner's First Print Confirm the $1T Thesis?")
- **Executive thesis** (2-3 short paragraphs max with bullet points):
  - What we expect from this print in 1-2 sentences
  - 4-6 bullet points covering: our EPS estimate vs consensus, guidance expectations, key metrics to watch, what would move the stock, key debates
  - Keep it direct and opinionated — take a view, don't hedge everything
- **Key management quotes** from the most recent earnings call woven into the narrative where relevant. Do NOT put these under a separate heading. Integrate them naturally as supporting evidence for your thesis points. Format as indented blockquotes.

---

**PAGE 2: Estimates, Themes & News**

- **Consensus Estimates Table** (single table, labeled as a figure):
  - Columns: Metric | Consensus | Our Estimate | y/y Change
  - Rows: Revenue, EPS, Gross Margin, Operating Income, and 2-3 company-specific KPIs that matter (e.g., comp sales, eComm growth, membership revenue — whatever the Street cares about for THIS company)
  - **Color-coding is strictly mechanical:** If the y/y change value is negative, use `class="neg"` (red). If positive, use `class="pos"` (green). If zero or N/A, use `class="neutral"`. The sign of the number determines the class — do NOT override based on interpretation. A -1.1% is ALWAYS red, even if the decline is small.
  - This is the ONLY guidance/estimates section. Do not repeat estimate data elsewhere.

- **Key Metrics Beyond Headline EPS** (bulleted list, 3-5 items):
  - The specific metrics that will determine if this is a good or bad quarter beyond the EPS number
  - For each: what the metric is, what consensus/management expects, why it matters
  - Be specific: "Walmart Connect ad revenue growth (consensus ~30% y/y, 3Q was 33%)"

- **Themes to Watch** (3-5 bullets):
  - Forward-looking items for the upcoming report
  - What management needs to deliver on, what could surprise, what the bears are focused on
  - Each theme: 1-2 sentences max

- **Recent News & Developments** (3-5 bullets):
  - Material news from the last 60 days, one line each
  - Date + headline + brief impact assessment
  - Only include items that could affect the upcoming print or guidance
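
The mechanical color-coding for the Consensus Estimates Table can be sketched as below. The helper names are hypothetical. The class goes on the `<td>` next to `num`, as in the markup in `report-template.md`.

```python
def change_class(value):
    """The sign alone picks the class; None stands for N/A."""
    if value is None or value == 0:
        return "neutral"
    return "neg" if value < 0 else "pos"


def change_cell(value, ref_id):
    """Hypothetical helper: build a y/y cell with its appendix hyperlink."""
    if value is None:
        return '<td class="num neutral">N/A</td>'
    link = f'<a href="#ref-{ref_id}" class="data-ref">{value:+.1f}%</a>'
    return f'<td class="num {change_class(value)}">{link}</td>'


print(change_cell(-1.1, 7))
# <td class="num neg"><a href="#ref-7" class="data-ref">-1.1%</a></td>
```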

---

**PAGES 3-5: Figures (all charts and tables)**

All figures are numbered sequentially. Every figure has a title and source line.

- **Figure 1: Quarterly Revenue & Diluted EPS** — Bar/line combo, 8 quarters
- **Figure 2: Margin Trends (Gross & Operating %)** — Dual line chart, 8 quarters
- **Figure 3: Revenue Growth y/y %** — Bar chart with green/red conditional coloring. **Only include quarters where both current and year-ago data exist** (typically the most recent 4 quarters from the 8 fetched). Do NOT include quarters where y/y cannot be computed — the chart should have 4 bars, not 8.
- **Figure 4: Business Segment Revenue** — Table: Segment | Latest Q Rev ($M) | % of Total | y/y Change
- **Figure 5: 1-Year Stock Price with Earnings Dates** — Price line with vertical annotation lines at earnings dates, labeled with quarter and 1-day post-earnings move
- **Figure 6: Stock Performance vs. Competitors (Indexed to 100)** — Multi-line chart, subject company as thick solid line, competitors as thinner dashed lines
- **Figure 7: LTM P/E vs. Competitors** — Horizontal bar chart, subject company highlighted in navy
- **Figure 8: Competitor Comparison Table** — Ticker | Company | Mkt Cap | LTM P/E | NTM P/E | YTD % | 1-Yr %
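
A sketch of the arithmetic behind Figures 5 and 6; check `report-template.md` first, since its helpers may already perform part of it. The function names and prices are hypothetical. The `before_open` flag is an assumption, because `earnings-dates.csv` records only the date and not whether results came out before the open or after the close.

```python
def index_to_100(closes):
    """Rebase a price series so the common base date equals 100."""
    base = closes[0]
    return [round(c / base * 100, 2) for c in closes]


def one_day_move(closes_by_date, earnings_date, before_open):
    """Close-to-close move over the first session that reflects the release."""
    dates = sorted(closes_by_date)
    if earnings_date not in closes_by_date:
        return None
    # After-close releases are priced in on the next trading day.
    i = dates.index(earnings_date) + (0 if before_open else 1)
    if i < 1 or i >= len(dates):
        return None
    return closes_by_date[dates[i]] / closes_by_date[dates[i - 1]] - 1


# Invented prices around an earnings date.
closes = {"2025-07-31": 50.0, "2025-08-01": 52.0, "2025-08-04": 51.48}
print(index_to_100(list(closes.values())))  # [100.0, 104.0, 102.96]
print(f"{one_day_move(closes, '2025-08-01', True):+.1%}")  # +4.0%
print(f"{one_day_move(closes, '2025-08-01', False):+.1%}")  # -1.0%
```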

---

**APPENDIX: Data Sources & Calculations (MANDATORY — DO NOT SKIP OR ABBREVIATE)**

The appendix MUST begin with the AI disclaimer banner: `<div class="ai-disclaimer">Analysis is AI-generated — please confirm all outputs</div>`

The final page(s) of the report MUST include an Appendix table that documents **every claim** — numeric and non-numeric — cited in the report. **Every number that appears in the report body must have a corresponding row in this appendix, and every such number in the report body must be a clickable `<a href="#ref-N">` hyperlink that scrolls to its appendix row.** If a number appears in the report without a hyperlink to the appendix, the report is incomplete.
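
A rough check that links and appendix rows line up, assuming the finished HTML is available as a string and attributes are quoted. The function `audit_refs` and the sample markup are hypothetical.

```python
import re
from collections import Counter

HREF_RE = re.compile(r"""href=["']#ref-(\d+)["']""")
ID_RE = re.compile(r"""(?<![\w-])id=["']ref-(\d+)["']""")


def audit_refs(html):
    """Hypothetical helper: report broken, unused and repeated reference IDs."""
    linked = {int(n) for n in HREF_RE.findall(html)}
    defined = Counter(int(n) for n in ID_RE.findall(html))
    return {
        "dangling": sorted(linked - set(defined)),  # link with no appendix row
        "unused": sorted(set(defined) - linked),  # row nothing links to
        "duplicate": sorted(n for n, k in defined.items() if k > 1),
    }


html = '<a href="#ref-1">x</a><a href="#ref-3">y</a><tr id="ref-1"></tr><tr id="ref-2"></tr>'
print(audit_refs(html))  # {'dangling': [3], 'unused': [2], 'duplicate': []}
```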

- **Table columns**: Ref # | Fact | Value | Source & Derivation
- **Ref #**: Sequential ID matching the hyperlink anchors in the report body (`ref-1`, `ref-2`, etc.). Each row has an `id="ref-N"` attribute so hyperlinks scroll to it.
- **Fact**: Human-readable label (e.g., "Q3 FY2026 Revenue", "LTM P/E — WMT", "Management flagged tariff headwinds", "Barclays upgraded to Overweight")
- **Value**: The exact figure as displayed in the report (e.g., "$152.3B", "24.5%", "28.1x"). For non-numeric facts, leave blank or write "N/A".
- **Source & Derivation**: This is the critical column. **Every row must have a specific, detailed source — not just a label.** Follow these rules strictly:

  **For raw financial data from S&P Capital IQ (revenue, EPS, gross profit, operating income, net income, EBITDA, prices, market cap, etc.):**
  - State the MCP function used and its key parameters. Format: `S&P Capital IQ — [function_name](identifier='[TICKER]', line_item='[item]', period_type='[type]', period='[Q# FY####]')`
  - Examples:
    - `S&P Capital IQ — get_financial_line_item_from_identifiers(identifier='WMT', line_item='revenue', period_type='quarterly', period='Q3 FY2026')`
    - `S&P Capital IQ — get_financial_line_item_from_identifiers(identifier='WMT', line_item='diluted_eps', period_type='quarterly', period='Q3 FY2026')`
    - `S&P Capital IQ — get_prices_from_identifiers(identifier='WMT', periodicity='day')`
    - `S&P Capital IQ — get_capitalization_from_identifiers(identifier='WMT', capitalization='market_cap')`
  - **Do NOT just write "S&P Capital IQ" with no detail.** The reader must know exactly which data point from which tool call produced this number.

  **For calculated values (margins, growth rates, P/E, returns, y/y changes):**
  - Show the full formula with **hyperlinked components** — each component must be an `<a href="#ref-N">` link back to the appendix row for that raw data point. This is critical: the reader must be able to click through from the calculated value to each of its inputs.
  - Example: `Gross Margin = <a href='#ref-5'>Gross Profit $37.2B</a> / <a href='#ref-1'>Revenue $152.3B</a> = 24.4%. Source: S&P Capital IQ (calculated)`
  - Example: `LTM P/E = <a href='#ref-20'>Price $172.35</a> / (<a href='#ref-8'>Q1 EPS $1.47</a> + <a href='#ref-9'>Q2 EPS $1.84</a> + <a href='#ref-10'>Q3 EPS $1.53</a> + <a href='#ref-11'>Q4 EPS $1.80</a>) = $172.35 / $6.64 = 25.9x`
  - Example: `Revenue y/y growth = (<a href='#ref-12'>Q3 FY26 Rev $165.8B</a> - <a href='#ref-3'>Q3 FY25 Rev $160.8B</a>) / <a href='#ref-3'>Q3 FY25 Rev $160.8B</a> = +3.1%`
  - **Every formula component must be a clickable hyperlink.** Do NOT write formulas with plain-text numbers.

  **For transcript-sourced claims (quotes, management commentary, guidance):**
  - Write the **verbatim excerpt sentence** from the transcript.
  - Reference the transcript by its full name and the `key_dev_id` used to fetch it.
  - Format: `"[verbatim quote]" — [Speaker], [Title]. Source: [Q# FY#### Earnings Call Transcript] (key_dev_id: [ID])`
  - Example: `"We expect comp sales growth of 3-4% in Q4" — John Furner, CEO. Source: Q3 FY2026 Earnings Call Transcript (key_dev_id: 12345678)`

  **For Kensho Grounding search results (news, analyst ratings, consensus estimates):**
  - Write the key finding or excerpt from the search result.
  - **MANDATORY: Include the source URL** returned by the Kensho `search` tool as a clickable `<a href="[URL]" target="_blank">` hyperlink. This is the most important part — readers must be able to click through to the original source.
  - Format: `"[finding/excerpt]" — <a href="[URL]" target="_blank">[Source Title or Publication]</a>. Query: search("[query used]")`
  - Example: `"Barclays upgraded WMT to Overweight with $210 price target on Jan 15, 2026." — <a href="https://www.investing.com/news/barclays-upgrades-wmt" target="_blank">Investing.com, Jan 15 2026</a>. Query: search("WMT analyst ratings price target upgrades downgrades")`
  - If no URL was returned for a particular result, write "Source URL not available" and still include the search query.
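
The four source formats above can be sketched as small string builders. All function names here are hypothetical, and they only format text: none of them calls `kfinance` or `search`. The sketch assumes amounts are passed in billions of dollars.

```python
from html import escape

DASH = "\u2014"  # separator character used by the formats above


def capiq_source(function_name, **params):
    """Hypothetical: raw S&P data, cited by function name and parameters."""
    args = ", ".join(f"{key}='{value}'" for key, value in params.items())
    # quote=False escapes "&" in "S&P" but leaves the parameter quotes readable.
    return escape(f"S&P Capital IQ {DASH} {function_name}({args})", quote=False)


def margin_source(name, numerator, denominator):
    """Hypothetical: each input is (ref number, label, amount in $B)."""
    links = [
        f"<a href='#ref-{n}'>{escape(label)} ${amount:.1f}B</a>"
        for n, label, amount in (numerator, denominator)
    ]
    # Compute the result from the same amounts that appear in the links.
    ratio = numerator[2] / denominator[2]
    return f"{escape(name)} = {links[0]} / {links[1]} = {ratio:.1%}"


def transcript_source(quote, speaker, title, transcript, key_dev_id):
    """Hypothetical: verbatim quote with speaker, transcript name and ID."""
    text = (
        f'"{quote}" {DASH} {speaker}, {title}. '
        f"Source: {transcript} (key_dev_id: {key_dev_id})"
    )
    return escape(text, quote=False)


def kensho_source(finding, query, url=None, title=None):
    """Hypothetical: search finding with a link, or the no-URL fallback text."""
    if url:
        link = f'<a href="{escape(url)}" target="_blank">{escape(title or url)}</a>'
    else:
        link = "Source URL not available"
    finding, query = escape(finding, quote=False), escape(query, quote=False)
    return f'"{finding}" {DASH} {link}. Query: search("{query}")'


# Inputs reuse the gross margin example: 37.2 / 152.3 rounds to 24.4%.
print(margin_source("Gross Margin", (5, "Gross Profit", 37.2), (1, "Revenue", 152.3)))
```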

**Completeness check:** Before finalizing the report, scan every number in the report body. If any number is not wrapped in `<a href="#ref-N" class="data-ref">`, fix it. If any appendix row has a Source & Derivation that is just a bare label like "S&P Capital IQ" with no function call detail, fix it. If any calculated value's formula lacks hyperlinked components, fix it. If any Kensho-sourced claim lacks a source URL, fix it.
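
The hyperlink part of this check can be partly automated. The sketch below lists unlinked figures in the body and `#ref-N` links with no matching row. It treats everything from the element with `id="appendix"` (the ID that `report-template.md` gives the appendix) onward as appendix. The pattern only catches dollar amounts, percentages, and multiples, so it supplements a manual scan rather than replacing it.

```python
import re
from html.parser import HTMLParser

# Assumption: figures look like $152.3B, 24.4%, or 28.1x. Bare numbers are ignored.
FIGURE = re.compile(r"\$\d[\d,]*(?:\.\d+)?[BM]?|\d[\d,]*(?:\.\d+)?(?:%|x\b)")


class RefAudit(HTMLParser):
    """Hypothetical helper: collects unlinked figures, link targets, and IDs."""

    def __init__(self):
        super().__init__()
        self.in_ref = self.in_code = self.in_appendix = False
        self.targets, self.ids, self.unlinked = set(), set(), []

    def handle_starttag(self, tag, attrs):
        attrs = dict(attrs)
        if attrs.get("id"):
            self.ids.add(attrs["id"])
        if attrs.get("id") == "appendix":  # template ID; rest of page is treated as appendix
            self.in_appendix = True
        if tag in ("script", "style"):
            self.in_code = True
        if tag == "a":
            href = attrs.get("href") or ""
            if href.startswith("#ref-"):
                self.targets.add(href[1:])
            self.in_ref = "data-ref" in (attrs.get("class") or "").split()

    def handle_endtag(self, tag):
        if tag == "a":
            self.in_ref = False
        elif tag in ("script", "style"):
            self.in_code = False

    def handle_data(self, data):
        # Only body text outside data-ref links, scripts, and styles is scanned.
        if not (self.in_ref or self.in_code or self.in_appendix):
            self.unlinked += FIGURE.findall(data)


def audit(html):
    """Return (unlinked figures, ref targets with no matching id)."""
    parser = RefAudit()
    parser.feed(html)
    parser.close()
    return parser.unlinked, sorted(parser.targets - parser.ids)


sample = (
    '<p>Revenue <a href="#ref-1" class="data-ref">$152.3B</a>, margin 24.4%, '
    'P/E <a href="#ref-2" class="data-ref">28.1x</a></p>'
    '<table id="appendix"><tr id="ref-1"><td>$152.3B</td></tr></table>'
)
print(audit(sample))  # (['24.4%'], ['ref-2'])
```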

Group the appendix rows by section (Financials, Valuation, Estimates & Consensus, Transcript Claims, News & Analyst Commentary, Stock Performance) with subheadings. Use smaller font size (10-11px).
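
A minimal sketch of the grouping, assuming each row arrives as a `(section, row_html)` pair. The `render_appendix` name and the inline 10px style are illustrative choices. The subheading rows follow the markup in `report-template.md`.

```python
from html import escape

SECTIONS = [
    "Financials",
    "Valuation",
    "Estimates & Consensus",
    "Transcript Claims",
    "News & Analyst Commentary",
    "Stock Performance",
]


def render_appendix(rows):
    """Hypothetical: render (section, row_html) pairs under ordered subheadings."""
    unknown = {section for section, _ in rows} - set(SECTIONS)
    if unknown:
        # Fail loudly so a mislabeled row is not silently dropped.
        raise ValueError(f"unknown sections: {sorted(unknown)}")
    parts = [
        '<table style="font-size:10px">',  # assumption: inline style, 10-11px range
        "<tr><th>Ref #</th><th>Fact</th><th>Value</th>"
        "<th>Source &amp; Derivation</th></tr>",
    ]
    for section in SECTIONS:
        group = [row_html for name, row_html in rows if name == section]
        if group:  # skip the subheading when a section has no rows
            parts.append(
                f'<tr><td colspan="4" class="appendix-group">{escape(section)}</td></tr>'
            )
            parts.extend(group)
    parts.append("</table>")
    return "\n".join(parts)


# Placeholder rows, supplied out of section order.
table = render_appendix([
    ("Valuation", '<tr id="ref-2"></tr>'),
    ("Financials", '<tr id="ref-1"></tr>'),
])
print(table)
```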

---

## Phase 8: Output

1. Write the complete HTML file to `earnings-preview-[TICKER]-YYYY-MM-DD.html` in the current working directory.
2. Open it in the browser: `open earnings-preview-[TICKER]-YYYY-MM-DD.html` (macOS; use `xdg-open` on Linux).
3. Tell the user the file has been created and summarize the key findings.
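
Steps 1 and 2 can be sketched as follows. Both function names are hypothetical, `YYYY-MM-DD` is assumed to be the date the report is generated, and Python's `webbrowser` module stands in for the `open` command.

```python
import webbrowser
from datetime import date
from pathlib import Path


def report_filename(ticker, on):
    """Hypothetical: build earnings-preview-[TICKER]-YYYY-MM-DD.html."""
    return f"earnings-preview-{ticker}-{on.isoformat()}.html"


def write_report(ticker, html, directory=".", open_browser=True):
    """Hypothetical: write the report and optionally open the local file."""
    # Assumption: the filename uses today's date.
    path = Path(directory) / report_filename(ticker, date.today())
    path.write_text(html, encoding="utf-8")
    if open_browser:
        # as_uri() requires an absolute path, hence resolve().
        webbrowser.open(path.resolve().as_uri())
    return path


print(report_filename("WMT", date(2026, 1, 15)))  # earnings-preview-WMT-2026-01-15.html
```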

---

## Writing Guidelines

- **NO EMOJIS**: Do not use any emojis anywhere in the report. This is a professional research document.
- **CONCISE**: Target 4-5 printed pages. Every sentence must carry weight. Use bullets, not paragraphs, wherever possible. If a section feels long, cut it.
- **Be specific with numbers**: "$52.4B revenue, up 5.2% y/y" not "strong revenue growth."
- **Take a view**: This is an earnings preview, not a summary. State what you expect, what matters, and why. Be opinionated but back it with data.
- **Management quotes without headers**: Weave 3-4 key management quotes from the most recent call directly into the narrative as blockquotes. Do not create a "Key Management Quotes" section heading — let them flow naturally as supporting evidence.
- **Professional tone**: Sell-side equity research style — analytical, direct, data-driven.
- **Charts must use real data**: Populate every chart with actual MCP data. Never fabricate values.
- **Competitor context**: Frame valuation relative to peers. A 25x P/E means nothing without knowing peers trade at 20x or 35x.
- **Hyperlinked claims**: Every factual claim — numeric or qualitative — must be an `<a class="data-ref">` tag linking to its appendix entry. Numbers: `<a href="#ref-1" class="data-ref">$152.3B</a>`. Qualitative: `<a href="#ref-25" class="data-ref">management flagged tariff headwinds as the primary margin risk</a>`. No fact should appear without a traceable source in the appendix.
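
The "Be specific with numbers" and "Competitor context" guidelines come down to two small calculations, sketched here. The function names are hypothetical, the prior-year revenue and peer multiples are made-up inputs, and comparing against the peer median is an assumption rather than a rule of this skill.

```python
from statistics import median


def revenue_line(current_b, prior_b):
    """Hypothetical: state revenue in $B with its y/y change."""
    change = current_b / prior_b - 1
    direction = "up" if change >= 0 else "down"
    return f"${current_b:.1f}B revenue, {direction} {abs(change):.1%} y/y"


def pe_vs_peers(pe, peer_pes):
    """Hypothetical: frame a P/E as a premium or discount to the peer median."""
    peer = median(peer_pes)  # assumption: the median limits the effect of outliers
    gap = pe / peer - 1
    label = "premium" if gap >= 0 else "discount"
    return f"{pe:.1f}x P/E, a {abs(gap):.0%} {label} to the {peer:.1f}x peer median"


# Made-up inputs, for illustration only.
print(revenue_line(52.4, 49.8))       # $52.4B revenue, up 5.2% y/y
print(pe_vs_peers(25, [18, 20, 22]))  # 25.0x P/E, a 25% premium to the 20.0x peer median
print(pe_vs_peers(25, [33, 35, 37]))  # 25.0x P/E, a 29% discount to the 35.0x peer median
```

The same 25x multiple reads as a premium or a discount depending on the peer set. In the report, each of these figures still needs its `data-ref` link.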
