# HTML Report Template Reference

Use this template as the foundation for the single-company earnings preview HTML report. Customize the data, charts, and narrative content based on the research gathered in Phases 1-5.
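
Because the template is full of placeholders, it helps to scan a finished report for any that were left behind. This is a minimal sketch, assuming placeholders keep the template's forms (`[Bracketed Text]`, `ref-N`, `$X.XX`); `findPlaceholders` is a hypothetical helper, not part of the template.

```javascript
// Hypothetical helper: list the distinct placeholders still present in a report.
function findPlaceholders(html) {
  // Drop comments, scripts, and styles so JS arrays and CSS are not flagged.
  const markup = html
    .replace(/<!--[\s\S]*?-->/g, '')
    .replace(/<(script|style)\b[\s\S]*?<\/\1>/gi, '');
  // Assumed forms: bracketed text, the generic ref id, and X.X-style numbers.
  const pattern = /\[[^\]\n]+\]|ref-N\b|\$?\bX+\.X+/g;
  return [...new Set(markup.match(pattern) || [])];
}
```

Treat the result as a review list: legitimate brackets inside a quote (such as `[sic]`) are flagged too.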

## HTML Structure

The report is a single self-contained HTML file with:
- Embedded CSS (no external stylesheets)
- Chart.js loaded from CDN for interactive charts
- Print-friendly styles via `@media print`
- Responsive layout that works on screens and in print
- Target: 4-5 printed pages
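
The structural rules above can be spot-checked on the generated file. This is a rough sketch using regular expressions rather than a real HTML parser, assuming quoted `rel` attributes; `auditStructure` and its field names are hypothetical.

```javascript
// Hypothetical helper: summarize external dependencies and print support.
function auditStructure(html) {
  // Opening tags only; assumes rel="stylesheet" is quoted.
  const stylesheets = html.match(/<link\b[^>]*rel=["']stylesheet["'][^>]*>/gi) || [];
  const scripts = html.match(/<script\b[^>]*\bsrc=[^>]*>/gi) || [];
  return {
    externalStylesheets: stylesheets.length,
    externalScripts: scripts.length,
    // CDN scripts without an integrity attribute are loaded unverified.
    scriptsMissingIntegrity: scripts.filter(tag => !/\bintegrity=/i.test(tag)).length,
    hasPrintStyles: /@media\s+print/.test(html)
  };
}
```

A report that follows these rules should have zero external stylesheets, no scripts missing an integrity hash, and print styles present.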

## Complete Template

```html
<!DOCTYPE html>
<html lang="en">
<head>
  <meta charset="UTF-8">
  <meta name="viewport" content="width=device-width, initial-scale=1.0">
  <title>Earnings Preview — [COMPANY] ([TICKER]) — [DATE]</title>
  <script src="https://cdn.jsdelivr.net/npm/chart.js@4.4.7/dist/chart.umd.min.js" integrity="sha384-vsrfeLOOY6KuIYKDlmVH5UiBmgIdB1oEf7p01YgWHuqmOHfZr374+odEv96n9tNC" crossorigin="anonymous"></script>
  <script src="https://cdn.jsdelivr.net/npm/chartjs-plugin-annotation@3.1.0/dist/chartjs-plugin-annotation.min.js" integrity="sha384-3N9GHhCtN3CQef6tNfqgZlv7sQLYIkcChN+uaTZ7xVdzKYp/SjBNPxa92+hM7EAY" crossorigin="anonymous"></script>
  <style>
    /* ── Reset & Base ── */
    *, *::before, *::after { box-sizing: border-box; margin: 0; padding: 0; }
    html { font-size: 15px; }
    body {
      font-family: 'Arial Narrow', Arial, sans-serif;
      color: #1a1a2e;
      background: #fff;
      line-height: 1.6;
    }

    /* ── Layout ── */
    .page {
      max-width: 1100px;
      margin: 0 auto;
      padding: 40px 48px;
    }
    .page-break {
      page-break-before: always; /* legacy alias */
      break-before: page;
      border-top: 2px solid #1a1a4e;
      margin-top: 48px;
      padding-top: 32px;
    }

    /* ── Header / Cover ── */
    .cover-header {
      border-bottom: 3px solid #1a1a4e;
      padding-bottom: 16px;
      margin-bottom: 24px;
      display: flex;
      justify-content: space-between;
      align-items: flex-end;
    }
    .cover-header .brand {
      font-size: 24px;
      font-weight: bold;
      color: #1a1a4e;
      letter-spacing: 2px;
      text-transform: uppercase;
    }
    .cover-header .sector {
      font-size: 13px;
      color: #555;
    }
    .cover-header .date {
      font-size: 14px;
      color: #333;
      text-align: right;
    }
    .report-title {
      font-size: 26px;
      font-weight: bold;
      color: #1a1a2e;
      margin: 20px 0 16px 0;
      line-height: 1.3;
    }

    /* ── Executive Thesis ── */
    .executive-summary {
      font-size: 14px;
      line-height: 1.65;
      color: #222;
      margin-bottom: 16px;
    }
    .executive-summary p {
      margin-bottom: 10px;
      text-align: justify;
    }
    .executive-summary ul {
      margin: 8px 0 10px 20px;
      font-size: 13.5px;
    }
    .executive-summary ul li {
      margin-bottom: 5px;
      line-height: 1.5;
    }
    blockquote {
      border-left: 3px solid #b0b8c8;
      padding: 6px 14px;
      margin: 8px 0 8px 12px;
      font-style: italic;
      color: #444;
      background: #f9fafb;
      font-size: 12.5px;
      line-height: 1.5;
    }

    /* ── Section Headings ── */
    h2.section-title {
      font-size: 18px;
      font-weight: 700;
      color: #1a1a4e;
      border-bottom: 2px solid #1a1a4e;
      padding-bottom: 5px;
      margin: 28px 0 14px 0;
    }
    h3.subsection-title {
      font-size: 14px;
      font-weight: 600;
      color: #1a1a4e;
      margin: 16px 0 8px 0;
    }
    h4.figure-title {
      font-size: 12px;
      font-weight: 600;
      color: #444;
      margin: 14px 0 6px 0;
    }

    /* ── Tables ── */
    table {
      width: 100%;
      border-collapse: collapse;
      font-size: 12px;
      margin: 10px 0 16px 0;
    }
    thead th {
      background: #1a1a4e;
      color: #fff;
      padding: 7px 10px;
      text-align: left;
      font-weight: 600;
      font-size: 11px;
      text-transform: uppercase;
      letter-spacing: 0.5px;
    }
    tbody td {
      padding: 6px 10px;
      border-bottom: 1px solid #e0e0e0;
    }
    tbody tr:nth-child(even) {
      background: #f9fafb;
    }
    tbody tr:hover {
      background: #eef0f5;
    }
    .num { text-align: right; font-variant-numeric: tabular-nums; }
    .pos { color: #0d7a3e; font-weight: 600; }
    .neg { color: #c0392b; font-weight: 600; }
    .neutral { color: #555; }
    .highlight-row { background: #e8eaf6 !important; font-weight: 600; }

    /* ── Chart Containers ── */
    .chart-row {
      display: grid;
      grid-template-columns: 1fr 1fr;
      gap: 20px;
      margin: 12px 0 20px 0;
    }
    .chart-container {
      position: relative;
      background: #fafbfc;
      border: 1px solid #e8e8e8;
      border-radius: 4px;
      padding: 14px;
    }
    .chart-container canvas {
      max-height: 260px;
    }
    .chart-full {
      grid-column: 1 / -1;
    }

    /* ── Compact Lists ── */
    .key-metrics ul, .themes ul, .news-list ul {
      margin: 6px 0 6px 18px;
      font-size: 13px;
      line-height: 1.55;
    }
    .key-metrics li, .themes li, .news-list li {
      margin-bottom: 5px;
    }

    /* ── Data Reference Links ── */
    a.data-ref {
      color: #1a1a4e;
      text-decoration: none;
      border-bottom: 1px dotted transparent;
      transition: border-color 0.15s;
    }
    a.data-ref:hover {
      border-bottom-color: #1a1a4e;
    }

    /* ── Appendix ── */
    .appendix table {
      font-size: 10.5px;
    }
    .appendix thead th {
      font-size: 10px;
      padding: 5px 8px;
    }
    .appendix tbody td {
      padding: 4px 8px;
      font-size: 10.5px;
      vertical-align: top;
      line-height: 1.45;
    }
    .appendix .ref-id {
      font-weight: 600;
      color: #1a1a4e;
      white-space: nowrap;
    }
    .appendix .source-detail {
      font-size: 10px;
      color: #444;
    }
    .appendix .source-detail .formula {
      font-family: 'Courier New', monospace;
      font-size: 9.5px;
      color: #555;
    }
    .appendix .source-detail .excerpt {
      font-style: italic;
      color: #555;
    }
    .appendix .source-detail .src-label {
      font-weight: 600;
      color: #1a1a4e;
      font-size: 9.5px;
    }
    .appendix .source-detail a.data-ref {
      font-weight: 600;
    }
    .appendix a.src-url {
      color: #3366cc;
      text-decoration: underline;
      font-size: 10px;
      word-break: break-all;
    }
    .appendix a.src-url:hover {
      color: #1a1a4e;
    }
    .appendix .transcript-ref {
      font-weight: 600;
      color: #1a1a4e;
      font-size: 10px;
    }
    .appendix-group {
      font-size: 11px;
      font-weight: 700;
      color: #1a1a4e;
      background: #f0f1f5;
      padding: 4px 8px;
      text-transform: uppercase;
      letter-spacing: 0.5px;
    }

    /* ── Source / Footer ── */
    .source {
      font-size: 10px;
      color: #999;
      margin-top: 3px;
      font-style: italic;
    }
    .ai-disclaimer {
      background-color: #fff3cd;
      border: 1px solid #ffc107;
      border-radius: 4px;
      padding: 4px 10px;
      font-size: 11px;
      font-weight: 600;
      color: #664d03;
      text-align: center;
      margin-bottom: 12px;
    }
    .page-footer {
      border-top: 2px solid #1a1a4e;
      padding-top: 10px;
      margin-top: 32px;
      text-align: center;
    }
    .page-footer .footer-disclaimer {
      font-size: 11px;
      font-weight: 600;
      color: #664d03;
      background-color: #fff3cd;
      border: 1px solid #ffc107;
      border-radius: 4px;
      padding: 4px 10px;
      display: inline-block;
      margin-bottom: 4px;
    }
    .page-footer .footer-meta {
      font-size: 10px;
      color: #888;
    }

    /* ── Print Styles ── */
    @media print {
      body { font-size: 11px; }
      .page { padding: 16px; max-width: none; }
      .chart-container { break-inside: avoid; }
      table { break-inside: avoid; }
      .page-break { margin-top: 0; }
      .no-print { display: none; }
    }
  </style>
</head>
<body>
<div class="page">

  <!-- ════════════════════════════════════════════ -->
  <!-- PAGE 1: COVER & THESIS                       -->
  <!-- ════════════════════════════════════════════ -->
  <div class="ai-disclaimer">Analysis is AI-generated — please confirm all outputs</div>
  <div class="cover-header">
    <div>
      <div class="brand">Earnings Preview</div>
      <div class="sector">[Industry] | [TICKER]</div>
    </div>
    <div class="date">[Full Date]</div>
  </div>

  <h1 class="report-title">[Company Name] ([TICKER]) [Q# FY####] Earnings Preview: [Thematic Subtitle]</h1>

  <div class="executive-summary">
    <!-- Executive thesis: 2-3 short paragraphs + bullet points.
         What we expect, our EPS estimate vs consensus, guidance expectations,
         key metrics to watch, what would move the stock, key debates.
         Weave in 3-4 management quotes as blockquotes where they support the thesis.
         Do NOT create a separate "Key Management Quotes" section. -->

    <p>[Opening 1-2 sentences: what we expect from this print.]</p>

    <ul>
      <li><strong>EPS:</strong> We estimate <a href="#ref-1" class="data-ref">$X.XX</a> vs consensus <a href="#ref-2" class="data-ref">$X.XX</a>, [rationale]</li>
      <li><strong>Revenue:</strong> We estimate <a href="#ref-3" class="data-ref">$XX.XB</a> vs consensus <a href="#ref-4" class="data-ref">$XX.XB</a>, [rationale]</li>
      <li><strong>Guidance:</strong> [What to expect on forward guidance]</li>
      <li><strong>Key metric:</strong> [Most important sub-headline metric to watch]</li>
      <li><strong>Stock catalyst:</strong> [What would move the stock up/down post-print]</li>
      <li><strong>Key debate:</strong> [What bulls and bears disagree on]</li>
    </ul>

    <blockquote>"[Key management quote supporting a thesis point]" — [Speaker], [Q# FY####] Earnings Call</blockquote>

    <p>[1-2 sentences tying it together — your overall read on the setup.]</p>

    <blockquote>"[Another supporting quote]" — [Speaker], [Q# FY####] Earnings Call</blockquote>
  </div>

  <!-- ════════════════════════════════════════════ -->
  <!-- PAGE 2: ESTIMATES, THEMES & NEWS             -->
  <!-- ════════════════════════════════════════════ -->
  <div class="page-break">

    <!-- Consensus Estimates Table (Figure label inline) -->
    <h2 class="section-title">Consensus Estimates — [Q# FY####]</h2>
    <h4 class="figure-title">[Q# FY####] Consensus Estimates</h4>
    <table>
      <thead>
        <tr>
          <th>Metric</th>
          <th class="num">Consensus</th>
          <th class="num">Our Estimate</th>
          <th class="num">y/y Change</th>
        </tr>
      </thead>
      <tbody>
        <tr><td>Revenue</td><td class="num"><a href="#ref-N" class="data-ref">$[XX.X]B</a></td><td class="num"><a href="#ref-N" class="data-ref">$[XX.X]B</a></td><td class="num [pos|neg]"><a href="#ref-N" class="data-ref">[+/-X.X%]</a></td></tr>
        <tr><td>Diluted EPS</td><td class="num"><a href="#ref-N" class="data-ref">$[X.XX]</a></td><td class="num"><a href="#ref-N" class="data-ref">$[X.XX]</a></td><td class="num [pos|neg]"><a href="#ref-N" class="data-ref">[+/-X.X%]</a></td></tr>
        <tr><td>Gross Margin</td><td class="num"><a href="#ref-N" class="data-ref">[XX.X%]</a></td><td class="num"><a href="#ref-N" class="data-ref">[XX.X%]</a></td><td class="num [pos|neg]"><a href="#ref-N" class="data-ref">[+/-XXbps]</a></td></tr>
        <tr><td>Operating Income</td><td class="num"><a href="#ref-N" class="data-ref">$[X.X]B</a></td><td class="num"><a href="#ref-N" class="data-ref">$[X.X]B</a></td><td class="num [pos|neg]"><a href="#ref-N" class="data-ref">[+/-X.X%]</a></td></tr>
        <!-- Add 2-3 company-specific KPIs below (e.g., comp sales, eComm growth, membership revenue) -->
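        <tr><td>[Company KPI 1]</td><td class="num"><a href="#ref-N" class="data-ref">[Value]</a></td><td class="num"><a href="#ref-N" class="data-ref">[Value]</a></td><td class="num [pos|neg]"><a href="#ref-N" class="data-ref">[Change]</a></td></tr>
        <tr><td>[Company KPI 2]</td><td class="num"><a href="#ref-N" class="data-ref">[Value]</a></td><td class="num"><a href="#ref-N" class="data-ref">[Value]</a></td><td class="num [pos|neg]"><a href="#ref-N" class="data-ref">[Change]</a></td></tr>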
      </tbody>
    </table>
    <div class="source">Source: Kensho, S&P Capital IQ</div>

    <!-- Key Metrics Beyond Headline EPS -->
    <h3 class="subsection-title">Key Metrics Beyond Headline EPS</h3>
    <div class="key-metrics">
      <ul>
        <li><strong>[Metric 1]:</strong> [What consensus/management expects, why it matters. Be specific with numbers.]</li>
        <li><strong>[Metric 2]:</strong> [Details]</li>
        <li><strong>[Metric 3]:</strong> [Details]</li>
        <!-- 3-5 items -->
      </ul>
    </div>

    <!-- Themes to Watch -->
    <h3 class="subsection-title">Themes to Watch</h3>
    <div class="themes">
      <ul>
        <li><strong>[Theme 1]:</strong> [1-2 sentences max. Forward-looking, specific.]</li>
        <li><strong>[Theme 2]:</strong> [Details]</li>
        <li><strong>[Theme 3]:</strong> [Details]</li>
        <!-- 3-5 themes -->
      </ul>
    </div>

    <!-- Recent News & Developments -->
    <h3 class="subsection-title">Recent News & Developments</h3>
    <div class="news-list">
      <ul>
        <li><strong>[Date]:</strong> [Headline] — [Brief impact assessment, one line]</li>
        <li><strong>[Date]:</strong> [Headline] — [Impact]</li>
        <li><strong>[Date]:</strong> [Headline] — [Impact]</li>
        <!-- 3-5 material items from last 60 days -->
      </ul>
    </div>
    <div class="source">Source: Kensho</div>

  </div>

  <!-- ════════════════════════════════════════════ -->
  <!-- PAGES 3-5: FIGURES                           -->
  <!-- All charts and tables, numbered sequentially -->
  <!-- ════════════════════════════════════════════ -->
  <div class="page-break">
    <h2 class="section-title">Financial & Competitive Analysis</h2>

    <!-- Figure 1: Quarterly Revenue & Diluted EPS -->
    <div class="chart-row">
      <div class="chart-container">
        <h4 class="figure-title">Figure 1: Quarterly Revenue & Diluted EPS</h4>
        <canvas id="chart-rev-eps"></canvas>
        <div class="source">Source: S&P Capital IQ</div>
      </div>

      <!-- Figure 2: Margin Trends -->
      <div class="chart-container">
        <h4 class="figure-title">Figure 2: Margin Trends (Gross & Operating %)</h4>
        <canvas id="chart-margins"></canvas>
        <div class="source">Source: S&P Capital IQ</div>
      </div>
    </div>

    <!-- Figure 3: Revenue Growth y/y % -->
    <div class="chart-row">
      <div class="chart-container chart-full">
        <h4 class="figure-title">Figure 3: Revenue Growth y/y (%)</h4>
        <canvas id="chart-rev-growth" style="max-height: 200px;"></canvas>
        <div class="source">Source: S&P Capital IQ</div>
      </div>
    </div>

    <!-- Figure 4: Business Segment Revenue -->
    <h4 class="figure-title">Figure 4: Business Segment Revenue</h4>
    <table>
      <thead>
        <tr>
          <th>Segment</th>
          <th class="num">Latest Q Rev ($M)</th>
          <th class="num">% of Total</th>
          <th class="num">y/y Change</th>
        </tr>
      </thead>
      <tbody>
        <!-- Populate from segment data. Color-code y/y change with pos/neg classes. -->
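        <!-- Sketch row: an assumed layout that mirrors the consensus table's placeholders and links. Repeat per segment. -->
        <tr><td>[Segment]</td><td class="num"><a href="#ref-N" class="data-ref">[X,XXX]</a></td><td class="num"><a href="#ref-N" class="data-ref">[XX.X%]</a></td><td class="num [pos|neg]"><a href="#ref-N" class="data-ref">[+/-X.X%]</a></td></tr>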
      </tbody>
    </table>
    <div class="source">Source: S&P Capital IQ</div>
  </div>

  <!-- Page break for stock & competitor charts -->
  <div class="page-break">

    <!-- Figure 5: 1-Year Stock Price with Earnings Dates -->
    <div class="chart-row">
      <div class="chart-container chart-full">
        <h4 class="figure-title">Figure 5: 1-Year Stock Price with Earnings Dates</h4>
        <canvas id="chart-price-annotated" style="max-height: 300px;"></canvas>
        <div class="source">Source: S&P Capital IQ</div>
      </div>
    </div>

    <!-- Figure 6: Stock Performance vs. Competitors (Indexed to 100) -->
    <div class="chart-row">
      <div class="chart-container chart-full">
        <h4 class="figure-title">Figure 6: Stock Performance vs. Competitors — 1 Year (Indexed to 100)</h4>
        <canvas id="chart-comp-perf" style="max-height: 300px;"></canvas>
        <div class="source">Source: S&P Capital IQ</div>
      </div>
    </div>
  </div>

  <div class="page-break">

    <!-- Figure 7: LTM P/E vs. Competitors -->
    <div class="chart-row">
      <div class="chart-container chart-full">
        <h4 class="figure-title">Figure 7: LTM P/E vs. Competitors</h4>
        <canvas id="chart-pe-comp" style="max-height: 280px;"></canvas>
        <div class="source">Source: S&P Capital IQ</div>
      </div>
    </div>

    <!-- Figure 8: Competitor Comparison Table -->
    <h4 class="figure-title">Figure 8: Competitor Comparison</h4>
    <table>
      <thead>
        <tr>
          <th>Ticker</th>
          <th>Company</th>
          <th class="num">Mkt Cap ($B)</th>
          <th class="num">LTM P/E</th>
          <th class="num">NTM P/E</th>
          <th class="num">YTD %</th>
          <th class="num">1-Yr %</th>
        </tr>
      </thead>
      <tbody>
        <!-- Highlight the subject company row with class="highlight-row" -->
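        <!-- Sketch row: an assumed layout for the subject company. Peer rows would use the same cells without the highlight class. -->
        <tr class="highlight-row"><td>[TICKER]</td><td>[Company Name]</td><td class="num"><a href="#ref-N" class="data-ref">[XXX.X]</a></td><td class="num"><a href="#ref-N" class="data-ref">[XX.X]x</a></td><td class="num"><a href="#ref-N" class="data-ref">[XX.X]x</a></td><td class="num [pos|neg]"><a href="#ref-N" class="data-ref">[+/-X.X%]</a></td><td class="num [pos|neg]"><a href="#ref-N" class="data-ref">[+/-X.X%]</a></td></tr>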
      </tbody>
    </table>
    <div class="source">Source: S&P Capital IQ</div>
  </div>

  <!-- ════════════════════════════════════════════ -->
  <!-- APPENDIX: DATA SOURCES & CALCULATIONS        -->
  <!-- ════════════════════════════════════════════ -->
  <div class="page-break appendix" id="appendix">
    <div class="ai-disclaimer">Analysis is AI-generated — please confirm all outputs</div>
    <h2 class="section-title">Appendix: Data Sources & Calculations</h2>
    <p style="font-size: 11px; color: #666; margin-bottom: 12px;">
      Every claim in this report is hyperlinked to its entry below. Click any highlighted text to jump here.
    </p>
    <table>
      <thead>
        <tr>
          <th style="width: 40px;">Ref</th>
          <th style="width: 170px;">Fact</th>
          <th style="width: 75px;">Value</th>
          <th>Source & Derivation</th>
        </tr>
      </thead>
      <tbody>
        <!-- Group: Quarterly Financials -->
        <tr><td colspan="4" class="appendix-group">Quarterly Financials</td></tr>
        <tr id="ref-1">
          <td class="ref-id">1</td>
          <td>[Q# FY#### Revenue]</td>
          <td class="num">$[XX.X]B</td>
          <td class="source-detail">
            <span class="src-label">S&P Capital IQ</span> — get_financial_line_item_from_identifiers(identifier='[TICKER]', line_item='revenue', period_type='quarterly', period='[Q# FY####]')
          </td>
        </tr>
        <tr id="ref-2">
          <td class="ref-id">2</td>
          <td>[Q# FY#### Diluted EPS]</td>
          <td class="num">$[X.XX]</td>
          <td class="source-detail">
            <span class="src-label">S&P Capital IQ</span> — get_financial_line_item_from_identifiers(identifier='[TICKER]', line_item='diluted_eps', period_type='quarterly', period='[Q# FY####]')
          </td>
        </tr>
        <tr id="ref-3">
          <td class="ref-id">3</td>
          <td>[Q# FY#### Gross Profit]</td>
          <td class="num">$[XX.X]B</td>
          <td class="source-detail">
            <span class="src-label">S&P Capital IQ</span> — get_financial_line_item_from_identifiers(identifier='[TICKER]', line_item='gross_profit', period_type='quarterly', period='[Q# FY####]')
          </td>
        </tr>
        <tr id="ref-4">
          <td class="ref-id">4</td>
          <td>[Q# FY#### Gross Margin]</td>
          <td class="num">[XX.X%]</td>
          <td class="source-detail">
            <span class="formula"><a href="#ref-3" class="data-ref">Gross Profit $XX.XB</a> / <a href="#ref-1" class="data-ref">Revenue $XX.XB</a> = XX.X%</span><br>
            <span class="src-label">S&P Capital IQ</span> (calculated)
          </td>
        </tr>
        <tr id="ref-5">
          <td class="ref-id">5</td>
          <td>[Q# FY#### Revenue y/y Growth]</td>
          <td class="num">[+/-X.X%]</td>
          <td class="source-detail">
            <span class="formula">(<a href="#ref-1" class="data-ref">[Q# FY## Rev $XX.XB]</a> - <a href="#ref-N" class="data-ref">[Prior-year Q# FY## Rev $XX.XB]</a>) / <a href="#ref-N" class="data-ref">[Prior-year Q# FY## Rev $XX.XB]</a> = X.X%</span><br>
            <span class="src-label">S&P Capital IQ</span> (calculated)
          </td>
        </tr>
        <!-- Continue for all financial data points. Replace each N with the row's number so every ref id is unique. -->

        <!-- Group: Valuation -->
        <tr><td colspan="4" class="appendix-group">Valuation</td></tr>
        <tr id="ref-N">
          <td class="ref-id">[N]</td>
          <td>Current Stock Price — [TICKER]</td>
          <td class="num">$[XXX.XX]</td>
          <td class="source-detail">
            <span class="src-label">S&P Capital IQ</span> — get_prices_from_identifiers(identifier='[TICKER]', periodicity='day')
          </td>
        </tr>
        <tr id="ref-N">
          <td class="ref-id">[N]</td>
          <td>Market Cap — [TICKER]</td>
          <td class="num">$[XXX.X]B</td>
          <td class="source-detail">
            <span class="src-label">S&P Capital IQ</span> — get_capitalization_from_identifiers(identifier='[TICKER]', capitalization='market_cap')
          </td>
        </tr>
        <tr id="ref-N">
          <td class="ref-id">[N]</td>
          <td>LTM P/E — [TICKER]</td>
          <td class="num">[XX.X]x</td>
          <td class="source-detail">
            <span class="formula"><a href="#ref-20" class="data-ref">Price $XXX.XX</a> / (<a href="#ref-8" class="data-ref">Q1 EPS $X.XX</a> + <a href="#ref-9" class="data-ref">Q2 EPS $X.XX</a> + <a href="#ref-10" class="data-ref">Q3 EPS $X.XX</a> + <a href="#ref-11" class="data-ref">Q4 EPS $X.XX</a>) = XX.Xx</span><br>
            <span class="src-label">S&P Capital IQ</span> (calculated)
          </td>
        </tr>
        <tr id="ref-N">
          <td class="ref-id">[N]</td>
          <td>NTM P/E — [TICKER]</td>
          <td class="num">[XX.X]x</td>
          <td class="source-detail">
            <span class="formula"><a href="#ref-20" class="data-ref">Price $XXX.XX</a> / (<a href="#ref-N" class="data-ref">Q4'25E $X.XX</a> + <a href="#ref-N" class="data-ref">Q1'26E $X.XX</a> + <a href="#ref-N" class="data-ref">Q2'26E $X.XX</a> + <a href="#ref-N" class="data-ref">Q3'26E $X.XX</a>) = XX.Xx</span><br>
            <span class="src-label">S&P Capital IQ</span> — get_consensus_estimates_from_identifiers(identifier='[TICKER]', period_type='quarterly', num_periods_forward=4). NTM EPS = sum of next 4 quarterly consensus mean EPS estimates.
          </td>
        </tr>

        <!-- Group: Transcript Claims -->
        <tr><td colspan="4" class="appendix-group">Transcript Claims</td></tr>
        <tr id="ref-N">
          <td class="ref-id">[N]</td>
          <td>[Fact, e.g., "Management guided comp sales +3-4%"]</td>
          <td class="num">N/A</td>
          <td class="source-detail">
            <span class="excerpt">[Verbatim excerpt, e.g., "We expect comp sales growth of 3-4% in Q4, driven by continued strength in grocery and health &amp; wellness."]</span><br>
            <span class="src-label">Source:</span> <span class="transcript-ref">[Q# FY#### Earnings Call Transcript]</span> (key_dev_id: [ID]) — [Speaker Name], [Title]
          </td>
        </tr>

        <!-- Group: Estimates & Consensus -->
        <tr><td colspan="4" class="appendix-group">Estimates & Consensus</td></tr>
        <tr id="ref-N">
          <td class="ref-id">[N]</td>
          <td>Consensus EPS — [Q# FY####]</td>
          <td class="num">$[X.XX]</td>
          <td class="source-detail">
            <span class="excerpt">"Consensus EPS estimate of $X.XX, revised up from $X.XX over the past 90 days."</span><br>
            <a href="https://[source-url-from-kensho-search]" target="_blank" class="src-url">[Source Title / Publication Name]</a><br>
            <span class="src-label">Query:</span> search("[TICKER] earnings estimates consensus EPS revenue upcoming quarter")
          </td>
        </tr>

        <!-- Group: News & Analyst Commentary -->
        <tr><td colspan="4" class="appendix-group">News & Analyst Commentary</td></tr>
        <tr id="ref-N">
          <td class="ref-id">[N]</td>
          <td>[e.g., "Barclays upgraded to Overweight"]</td>
          <td class="num">N/A</td>
          <td class="source-detail">
            <span class="excerpt">"Barclays upgraded WMT to Overweight with a $210 price target, citing accelerating eCommerce momentum."</span><br>
            <a href="https://[source-url-from-kensho-search]" target="_blank" class="src-url">[Source Title / Publication, Date]</a><br>
            <span class="src-label">Query:</span> search("[TICKER] analyst ratings price target upgrades downgrades")
          </td>
        </tr>

        <!-- Group: Stock Performance -->
        <tr><td colspan="4" class="appendix-group">Stock Performance</td></tr>
        <tr id="ref-N">
          <td class="ref-id">[N]</td>
          <td>YTD Return — [TICKER]</td>
          <td class="num">[+/-X.X%]</td>
          <td class="source-detail">
            <span class="formula">(<a href="#ref-N" class="data-ref">Current $XXX.XX</a> - <a href="#ref-N" class="data-ref">Dec 31 Close $XXX.XX</a>) / <a href="#ref-N" class="data-ref">Dec 31 Close $XXX.XX</a> = X.X%</span><br>
            <span class="src-label">S&P Capital IQ</span> (calculated from daily prices)
          </td>
        </tr>
      </tbody>
    </table>
  </div>

  <!-- ════════════════════════════════════════════ -->
  <!-- FOOTER                                       -->
  <!-- ════════════════════════════════════════════ -->
  <div class="page-footer">
    <div class="footer-disclaimer">Analysis is AI-generated — please confirm all outputs</div>
    <div class="footer-meta">Data: S&P Capital IQ, Kensho | [Month Day, Year]</div>
  </div>

</div>

<!-- ════════════════════════════════════════════════ -->
<!-- CHART.JS SCRIPTS                                 -->
<!-- ════════════════════════════════════════════════ -->
<script>
// ── Register Annotation Plugin ──
// The CDN-loaded annotation plugin must be explicitly registered.
// It is available as a global after the script tag loads.
if (window['chartjs-plugin-annotation']) {
  Chart.register(window['chartjs-plugin-annotation']);
}
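
// ── Sketch: Audit Appendix Links ──
// Every data-ref link should land on exactly one appendix row. A minimal sketch,
// assuming hrefs look like '#ref-1' and ids like 'ref-1'.
// findRefProblems is a hypothetical helper; nothing else in the template calls it.
function findRefProblems(hrefs, ids) {
  const seen = new Set();
  const duplicates = new Set();
  // The first occurrence of an id goes to seen; any repeat goes to duplicates.
  ids.forEach(id => (seen.has(id) ? duplicates : seen).add(id));
  // A link is broken when no element carries its target id.
  const broken = [...new Set(hrefs)].filter(h => !seen.has(h.replace(/^#/, '')));
  return { broken: broken, duplicates: [...duplicates] };
}
// Usage from the browser console:
// findRefProblems(
//   [...document.querySelectorAll('a.data-ref')].map(a => a.getAttribute('href')),
//   [...document.querySelectorAll('[id^="ref-"]')].map(el => el.id)
// );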

// ── Chart Defaults ──
Chart.defaults.font.family = "'Arial Narrow', Arial, sans-serif";
Chart.defaults.font.size = 11;
Chart.defaults.color = '#555';
Chart.defaults.plugins.legend.position = 'bottom';
Chart.defaults.plugins.legend.labels.boxWidth = 12;

// ── Color Palette ──
const COLORS = {
  navy:     '#1a1a4e',
  blue:     '#3366cc',
  teal:     '#0d9488',
  orange:   '#e67e22',
  red:      '#c0392b',
  green:    '#27ae60',
  purple:   '#8e44ad',
  gray:     '#7f8c8d',
  lightBlue:'#85c1e9',
  gold:     '#f0b429',
};
const COMP_COLORS = [
  COLORS.navy, COLORS.blue, COLORS.teal,
  COLORS.orange, COLORS.red, COLORS.green,
  COLORS.purple, COLORS.gold
];
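
// ── Sketch: Scale Revenue for Figure 1 ──
// createRevEpsChart labels its axis in $B by default. A minimal sketch for
// a revenue series that is in $M (check the units the data source returns).
// toBillions is a hypothetical helper.
function toBillions(millions) {
  // Convert to $B rounded to one decimal; missing quarters stay null.
  return millions.map(v => v == null ? null : Math.round(v / 100) / 10);
}
// Usage with illustrative numbers:
// createRevEpsChart('chart-rev-eps', ['Q1', 'Q2'], toBillions([12340, 13100]), [1.10, 1.25]);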

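// ── Helper: Revenue & EPS Combo Chart ──
// revenueData (bars, left axis) and epsData (line, right axis) align by index with labels.
// revLabel is optional and defaults to 'Revenue ($B)'.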
function createRevEpsChart(canvasId, labels, revenueData, epsData, revLabel) {
  const ctx = document.getElementById(canvasId);
  if (!ctx) return;
  new Chart(ctx, {
    type: 'bar',
    data: {
      labels: labels,
      datasets: [
        {
          label: revLabel || 'Revenue ($B)',
          data: revenueData,
          backgroundColor: COLORS.navy + 'cc',
          borderColor: COLORS.navy,
          borderWidth: 1,
          yAxisID: 'y',
          order: 2
        },
        {
          label: 'Diluted EPS',
          data: epsData,
          type: 'line',
          borderColor: COLORS.orange,
          backgroundColor: COLORS.orange,
          borderWidth: 2.5,
          pointRadius: 4,
          pointBackgroundColor: COLORS.orange,
          tension: 0.3,
          yAxisID: 'y1',
          order: 1
        }
      ]
    },
    options: {
      responsive: true,
      interaction: { mode: 'index', intersect: false },
      scales: {
        y: {
          position: 'left',
          title: { display: true, text: revLabel || 'Revenue ($B)', font: { size: 11 } },
          grid: { color: '#eee' }
        },
        y1: {
          position: 'right',
          title: { display: true, text: 'EPS ($)', font: { size: 11 } },
          grid: { drawOnChartArea: false }
        }
      }
    }
  });
}
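
// ── Sketch: Margin Series for Figure 2 ──
// Applies the appendix formula (profit / revenue) per quarter and returns percent
// values, which the chart's axis expects. A minimal sketch, assuming both arrays
// share units and order. marginSeries is a hypothetical helper.
function marginSeries(profit, revenue) {
  // Missing profit, or missing/zero revenue, yields null instead of NaN or Infinity.
  return profit.map((p, i) => (p == null || !revenue[i]) ? null : (p / revenue[i]) * 100);
}
// Usage (labels, revenue, grossProfit, opIncome are assumed arrays):
// createMarginChart('chart-margins', labels,
//   marginSeries(grossProfit, revenue), marginSeries(opIncome, revenue));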

// ── Helper: Margin Trend Chart ──
// grossMargins and opMargins are percent values (24.5, not 0.245).
function createMarginChart(canvasId, labels, grossMargins, opMargins) {
  const ctx = document.getElementById(canvasId);
  if (!ctx) return;
  new Chart(ctx, {
    type: 'line',
    data: {
      labels: labels,
      datasets: [
        {
          label: 'Gross Margin %',
          data: grossMargins,
          borderColor: COLORS.blue,
          backgroundColor: COLORS.blue + '20',
          borderWidth: 2.5,
          pointRadius: 4,
          fill: false,
          tension: 0.3
        },
        {
          label: 'Operating Margin %',
          data: opMargins,
          borderColor: COLORS.teal,
          backgroundColor: COLORS.teal + '20',
          borderWidth: 2.5,
          pointRadius: 4,
          fill: false,
          tension: 0.3
        }
      ]
    },
    options: {
      responsive: true,
      scales: {
        y: {
          title: { display: true, text: 'Margin (%)', font: { size: 11 } },
          grid: { color: '#eee' },
          ticks: { callback: v => v.toFixed(1) + '%' }
        }
      }
    }
  });
}
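
// ── Sketch: y/y Growth for Figure 3 ──
// Applies the appendix formula (current - prior year) / prior year. A minimal
// sketch, assuming consecutive quarters ordered oldest first, so the prior-year
// quarter sits four positions earlier. yoyGrowth is a hypothetical helper.
function yoyGrowth(revenue) {
  // The first four quarters have no prior-year comparison and are dropped.
  return revenue.slice(4).map((v, i) => {
    const prior = revenue[i];
    return (v == null || !prior) ? null : ((v - prior) / prior) * 100;
  });
}
// Usage (labels and revenue are assumed arrays); trim labels to match:
// createRevGrowthChart('chart-rev-growth', labels.slice(4), yoyGrowth(revenue));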

// ── Helper: Revenue Growth Bar Chart ──
// growthData holds percent values; bars are green when >= 0 and red when negative.
function createRevGrowthChart(canvasId, labels, growthData) {
  const ctx = document.getElementById(canvasId);
  if (!ctx) return;
  new Chart(ctx, {
    type: 'bar',
    data: {
      labels: labels,
      datasets: [{
        label: 'Revenue Growth y/y %',
        data: growthData,
        backgroundColor: growthData.map(v => v >= 0 ? COLORS.green + 'cc' : COLORS.red + 'cc'),
        borderColor: growthData.map(v => v >= 0 ? COLORS.green : COLORS.red),
        borderWidth: 1
      }]
    },
    options: {
      responsive: true,
      scales: {
        y: {
          title: { display: true, text: 'Growth (%)', font: { size: 11 } },
          grid: { color: '#eee' },
          ticks: { callback: v => v.toFixed(1) + '%' }
        }
      },
      plugins: { legend: { display: false } }
    }
  });
}
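
// ── Sketch: Earnings Markers for Figure 5 ──
// One way to build the earningsDates argument. A minimal sketch, assuming labels
// are sorted 'YYYY-MM-DD' trading days. The move compares the close on the
// earnings date to the next trading day's close. buildEarningsDates is
// hypothetical.
function buildEarningsDates(labels, prices, events) {
  return events.flatMap(ev => {
    // Position of the earnings date in the daily labels.
    const day = labels.indexOf(ev.date);
    if (day === -1) return [];
    // Skip events without a next trading day close in the window.
    if (day + 1 >= prices.length) return [];
    const pct = (prices[day + 1] / prices[day] - 1) * 100;
    const move = (pct >= 0 ? '+' : '') + pct.toFixed(1) + '%';
    return [{ date: labels[day], label: ev.label, move: move }];
  });
}
// Usage (labels, prices, events are assumed arrays):
// createAnnotatedPriceChart('chart-price-annotated', labels, prices,
//   buildEarningsDates(labels, prices, events), '[TICKER]');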

// ── Helper: Earnings-Annotated Stock Price Chart ──
// earningsDates: [{ date: 'an entry from labels', label: 'Q# FY##', move: '+X.X%' }, ...]
function createAnnotatedPriceChart(canvasId, labels, prices, earningsDates, ticker) {
  const ctx = document.getElementById(canvasId);
  if (!ctx) return;
  const annotations = {};
  earningsDates.forEach((ed, i) => {
    let xValue = ed.date;
    const isNeg = ed.move.startsWith('-');
    annotations['earnings' + i] = {
      type: 'line',
      xMin: xValue,
      xMax: xValue,
      borderColor: isNeg ? '#c0392b' : '#0d7a3e',
      borderWidth: 2,
      borderDash: [6, 4],
      label: {
        display: true,
        content: ed.label + ' (' + ed.move + ')',
        position: i % 2 === 0 ? 'start' : 'end',
        backgroundColor: isNeg ? '#c0392b' : '#0d7a3e',
        color: '#fff',
        font: { size: 10, weight: 'bold' },
        padding: { top: 3, bottom: 3, left: 6, right: 6 },
        borderRadius: 3
      }
    };
  });
  new Chart(ctx, {
    type: 'line',
    data: {
      labels: labels,
      datasets: [{
        label: ticker + ' Close',
        data: prices,
        borderColor: COLORS.navy,
        backgroundColor: COLORS.navy + '15',
        borderWidth: 1.5,
        pointRadius: 0,
        pointHitRadius: 4,
        fill: true,
        tension: 0.1
      }]
    },
    options: {
      responsive: true,
      interaction: { mode: 'index', intersect: false },
      scales: {
        x: { type: 'category', ticks: { maxTicksLimit: 12, font: { size: 10 } }, grid: { display: false } },
        y: { title: { display: true, text: 'Price ($)', font: { size: 11 } }, grid: { color: '#eee' } }
      },
      plugins: {
        annotation: { annotations: annotations },
        tooltip: { callbacks: { label: ctx => ticker + ': $' + ctx.raw.toFixed(2) } }
      }
    }
  });
}
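
// ── Sketch: Align Competitor Prices for Figure 6 ──
// All datasets share one labels array, so each ticker's prices must line up with
// it by date (exchanges can have different holidays). A minimal sketch, assuming
// rows look like { date, close }; alignToLabels and those fields are hypothetical.
function alignToLabels(labels, rows) {
  const byDate = new Map(rows.map(r => [r.date, r.close]));
  let last = null;
  // Carry the last seen close forward over gaps; leading gaps stay null.
  return labels.map(d => {
    if (byDate.has(d)) last = byDate.get(d);
    return last;
  });
}
// Start labels on a date every ticker traded so all lines index to 100 together.
// Usage (labels and rows are assumed arrays):
// createCompPerfChart('chart-comp-perf', labels,
//   [{ label: '[TICKER]', data: alignToLabels(labels, rows), isSubject: true }]);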

// ── Helper: Competitor Indexed Performance Chart ──
// datasets: [{ label: 'TICKER', data: [price1, price2, ...], color: '#xxx', isSubject: true/false }, ...]
function createCompPerfChart(canvasId, labels, datasets) {
  const ctx = document.getElementById(canvasId);
  if (!ctx) return;
  const chartDatasets = datasets.map((ds, i) => {
    const base = ds.data[0] || 1;
    return {
      label: ds.label,
      data: ds.data.map(v => (v / base) * 100),
      borderColor: ds.color || COMP_COLORS[i % COMP_COLORS.length],
      backgroundColor: 'transparent',
      borderWidth: ds.isSubject ? 3 : 1.5,
      borderDash: ds.isSubject ? [] : [4, 2],
      pointRadius: 0,
      tension: 0.2
    };
  });
  new Chart(ctx, {
    type: 'line',
    data: { labels: labels, datasets: chartDatasets },
    options: {
      responsive: true,
      interaction: { mode: 'index', intersect: false },
      scales: {
        y: { title: { display: true, text: 'Indexed (100 = Start)', font: { size: 11 } }, grid: { color: '#eee' } },
        x: { ticks: { maxTicksLimit: 12 } }
      },
      plugins: {
        tooltip: { callbacks: { label: ctx => ctx.dataset.label + ': ' + ctx.raw.toFixed(1) } }
      }
    }
  });
}

// ── Helper: LTM P/E Horizontal Bar Chart ──
// companies: [{ label: 'TICKER', pe: 25.3, isSubject: true/false }, ...]
function createPEChart(canvasId, companies) {
  const ctx = document.getElementById(canvasId);
  if (!ctx) return;
  companies.sort((a, b) => b.pe - a.pe);
  new Chart(ctx, {
    type: 'bar',
    data: {
      labels: companies.map(c => c.label),
      datasets: [{
        label: 'LTM P/E',
        data: companies.map(c => c.pe),
        backgroundColor: companies.map(c => c.isSubject ? COLORS.navy : COLORS.lightBlue),
        borderColor: companies.map(c => c.isSubject ? COLORS.navy : COLORS.blue),
        borderWidth: 1
      }]
    },
    options: {
      indexAxis: 'y',
      responsive: true,
      scales: {
        x: {
          title: { display: true, text: 'LTM P/E', font: { size: 11 } },
          grid: { color: '#eee' }
        },
        y: {
          ticks: { font: { size: 12, weight: 'bold' } }
        }
      },
      plugins: {
        legend: { display: false },
        tooltip: {
          callbacks: { label: ctx => 'P/E: ' + ctx.raw.toFixed(1) + 'x' }
        }
      }
    }
  });
}

// ═══════════════════════════════════════════════
// HELPER FUNCTIONS DEFINED ABOVE — DO NOT REWRITE THEM.
// Use ONLY these functions to create charts.
// DO NOT write custom inline Chart.js code.
// ═══════════════════════════════════════════════

</script>

<!-- ═══════════════════════════════════════════════════════════ -->
<!-- CHART DATA — EACH CHART IN ITS OWN SCRIPT + TRY-CATCH     -->
<!-- An error in one chart must NOT break the others: separate  -->
<!-- script tags isolate syntax errors, try-catch runtime ones. -->
<!-- MANDATORY: Use the helper functions above. No custom code. -->
<!-- ═══════════════════════════════════════════════════════════ -->

<!-- Figure 1: Revenue & EPS -->
<script>
try {
  createRevEpsChart('chart-rev-eps',
    ['Q1 FY24','Q2 FY24','Q3 FY24','Q4 FY24','Q1 FY25','Q2 FY25','Q3 FY25','Q4 FY25'],
    [152.3, 161.6, 160.8, 173.4, 161.5, 169.3, 165.8, 178.0],  // revenue in $B
    [1.47, 1.84, 1.53, 1.80, 1.56, 1.92, 1.60, 1.90],          // diluted EPS
    'Revenue ($B)'
  );
} catch(e) { console.error('Figure 1 error:', e); }
</script>

<!-- Figure 2: Margin Trends -->
<script>
try {
  createMarginChart('chart-margins',
    ['Q1 FY24','Q2 FY24','Q3 FY24','Q4 FY24','Q1 FY25','Q2 FY25','Q3 FY25','Q4 FY25'],
    [24.0, 24.4, 24.2, 23.8, 24.5, 24.8, 24.6, 24.1],  // gross margin %
    [4.2, 5.1, 4.5, 4.8, 4.6, 5.3, 4.7, 5.0]            // operating margin %
  );
} catch(e) { console.error('Figure 2 error:', e); }
</script>

<!-- Figure 3: Revenue Growth y/y — ONLY quarters where y/y can be computed (most recent 4) -->
<script>
try {
  createRevGrowthChart('chart-rev-growth',
    ['Q1 FY25','Q2 FY25','Q3 FY25','Q4 FY25'],  // Only 4 labels — quarters with y/y data
    [6.0, 4.8, 3.1, 2.7]                          // y/y revenue growth % for those 4 quarters
  );
} catch(e) { console.error('Figure 3 error:', e); }
</script>

<!-- Figure 5: Annotated Stock Price -->
<script>
try {
  createAnnotatedPriceChart('chart-price-annotated',
    ['2025-02-18','2025-02-19'],  // ... daily date labels for 1 year
    [170.5, 171.2],               // ... daily closing prices
    [  // each earnings date must exactly match one of the daily date labels
      { date: '2025-05-15', label: 'Q1 FY26', move: '+3.2%' },
      { date: '2025-08-15', label: 'Q2 FY26', move: '-1.8%' }
    ],
    'WMT'
  );
} catch(e) { console.error('Figure 5 error:', e); }
</script>

<!-- Figure 6: Competitor Indexed Performance -->
<script>
try {
  createCompPerfChart('chart-comp-perf',
    ['2025-02-18','2025-03-18'],  // ... date labels
    [
      { label: 'WMT', data: [170.5, 172.3], isSubject: true },
      { label: 'COST', data: [580.2, 595.1], isSubject: false },
      { label: 'TGT', data: [142.0, 138.5], isSubject: false }
    ]
  );
} catch(e) { console.error('Figure 6 error:', e); }
</script>

<!-- Figure 7: LTM P/E Comparison -->
<script>
try {
  createPEChart('chart-pe-comp', [
    { label: 'COST', pe: 52.3, isSubject: false },
    { label: 'WMT', pe: 28.1, isSubject: true },
    { label: 'TGT', pe: 15.6, isSubject: false },
    { label: 'BJ', pe: 22.4, isSubject: false }
  ]);
} catch(e) { console.error('Figure 7 error:', e); }
</script>

</body>
</html>
```

## Chart.js Implementation Notes

### Figure 2: Revenue & EPS Chart
- **Type**: Combo bar + line
- **Bars**: Quarterly revenue on left y-axis
- **Line**: Diluted EPS on right y-axis
- **Labels**: Quarter identifiers (e.g., "Q1 FY24")
- Use 8 quarters of data

### Figure 3: Margin Trend Chart
- **Type**: Dual line chart
- **Lines**: Gross margin % and operating margin %
- **Y-axis**: Percentage with 1 decimal place
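
`createMarginChart` takes margins already expressed as percentages. A minimal sketch of that conversion, assuming gross margin is gross profit over revenue and operating margin is operating income over revenue; the `marginSeries` name and the input values are hypothetical placeholders, not part of the template.

```javascript
// Hypothetical helper: per-quarter margin in %, rounded to 1 decimal place.
// Assumes both arrays cover the same quarters in the same order and units.
function marginSeries(numerators, revenues) {
  return revenues.map((rev, i) => Math.round((numerators[i] / rev) * 1000) / 10);
}

// Placeholder inputs for two quarters
const revenue = [200, 250];
const grossMargin = marginSeries([48, 61.25], revenue);    // [24, 24.5]
const operatingMargin = marginSeries([9, 12.5], revenue);  // [4.5, 5]
```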

### Figure 3: Revenue Growth Chart
- **Type**: Bar chart with conditional coloring
- **Green bars**: Positive growth quarters
- **Red bars**: Negative growth quarters
- **IMPORTANT**: Only include quarters where y/y growth can be computed (i.e., where both the current quarter AND the year-ago quarter exist in `financials.csv`). Eight consecutive quarters of raw data yield 4 bars, NOT 8. Do not pass labels for quarters without y/y data.
- No legend needed (self-explanatory)
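
One way to apply the y/y rule is to pair each quarter with the one four positions earlier and drop any quarter without a pair. This sketch assumes the quarters are consecutive and ordered oldest to newest; `yoyGrowth` is a hypothetical name. The inputs are the template's sample revenue values.

```javascript
// Hypothetical helper: returns only the quarters that have a year-ago comparison.
// Assumes consecutive quarters, oldest first.
function yoyGrowth(labels, revenue) {
  const result = { labels: [], growth: [] };
  for (let i = 4; i < revenue.length; i++) {
    const current = revenue[i];
    const yearAgo = revenue[i - 4];
    if (current == null || !yearAgo) continue;  // y/y cannot be computed
    result.labels.push(labels[i]);
    result.growth.push(Math.round((current / yearAgo - 1) * 1000) / 10);
  }
  return result;
}

const yoy = yoyGrowth(
  ['Q1 FY24','Q2 FY24','Q3 FY24','Q4 FY24','Q1 FY25','Q2 FY25','Q3 FY25','Q4 FY25'],
  [152.3, 161.6, 160.8, 173.4, 161.5, 169.3, 165.8, 178.0]
);
// yoy.labels: ['Q1 FY25','Q2 FY25','Q3 FY25','Q4 FY25']
// yoy.growth: [6, 4.8, 3.1, 2.7]
```

The result matches the sample arguments passed to `createRevGrowthChart` in the template.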

### Figure 4: Business Segment Revenue
- Use an HTML table (not a chart)
- Columns: Segment | Latest Q Rev ($M) | % of Total | y/y Change
- Color-code y/y change cells with the `pos`/`neg` classes
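
The four columns can be derived from two revenue figures per segment. A minimal sketch, assuming "% of Total" is measured against the sum of the listed segments; `segmentRows`, its field names, and the values are hypothetical, and the `data-ref` links that real cells need are omitted for brevity.

```javascript
// Hypothetical helper: one <tr> string per segment. Revenue inputs are in $M.
// Assumption: the total is the sum of the listed segments.
function segmentRows(segments) {
  const total = segments.reduce((sum, s) => sum + s.latest, 0);
  return segments.map(s => {
    const revenue = '$' + Math.round(s.latest).toLocaleString('en-US') + 'M';
    const share = ((s.latest / total) * 100).toFixed(1) + '%';
    const yoy = (s.latest / s.yearAgo - 1) * 100;
    const yoyText = (yoy < 0 ? '-' : '+') + Math.abs(yoy).toFixed(1) + '%';
    const cls = yoy < 0 ? 'neg' : 'pos';
    return `<tr><td>${s.name}</td><td>${revenue}</td><td>${share}</td><td class="${cls}">${yoyText}</td></tr>`;
  });
}

// Placeholder segments
const rows = segmentRows([
  { name: 'Segment A', latest: 3000, yearAgo: 2500 },
  { name: 'Segment B', latest: 1000, yearAgo: 1250 }
]);
```

If the company reports inter-segment eliminations, the segment sum can differ from consolidated revenue, so state which denominator was used in the appendix formula.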

### Figure 5: Earnings-Annotated Stock Price Chart
- **Type**: Line chart with annotation plugin vertical lines
- **Data**: 1 year of daily closing prices
- **Annotations**: Vertical dashed lines at each earnings date
- **Labels**: Quarter name + 1-day post-earnings stock move
- **Colors**: Green for positive reactions, red for negative
- **Calculating the 1-day move**: Percentage change from the close on the earnings date to the close on the next trading day
- **CRITICAL**: The annotation plugin MUST be registered before any chart is created: `Chart.register(window['chartjs-plugin-annotation'])`. This call is already in the template script block.
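
The 1-day move can be computed directly from the daily price arrays, producing the `{ date, label, move }` objects that `createAnnotatedPriceChart` expects. A minimal sketch, assuming the dates are trading days in ascending order; `oneDayMoves` and the prices are hypothetical.

```javascript
// Hypothetical helper: builds the earningsDates argument.
// Assumes dates and closes are parallel arrays of trading days, oldest first.
function oneDayMoves(dates, closes, earnings) {
  return earnings.flatMap(({ date, label }) => {
    const i = dates.indexOf(date);
    if (i === -1 || i + 1 >= closes.length) return [];  // date not charted, or no next close yet
    const pct = (closes[i + 1] / closes[i] - 1) * 100;
    // ASCII '-' matters: the chart helper picks red via move.startsWith('-')
    const move = (pct < 0 ? '-' : '+') + Math.abs(pct).toFixed(1) + '%';
    return [{ date, label, move }];
  });
}

// Placeholder prices
const moves = oneDayMoves(
  ['2025-05-14', '2025-05-15', '2025-05-16'],
  [99, 100, 103.2],
  [{ date: '2025-05-15', label: 'Q1 FY26' }]
);
// [{ date: '2025-05-15', label: 'Q1 FY26', move: '+3.2%' }]
```

This window captures the reaction when a company reports after the close. For a pre-market release, the reaction falls one session earlier (prior close to earnings-date close), so check the release time before labeling the move.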

### Figure 7: Competitor Indexed Performance Chart
- **Type**: Multi-line chart, rebased to 100
- **Subject company**: Solid thick line (borderWidth: 3)
- **Competitors**: Thinner dashed lines (borderWidth: 1.5, borderDash)
- This visual hierarchy makes the subject company immediately identifiable
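
`createCompPerfChart` rebases each series from its own starting price, so the lines are only comparable when every series starts on the same date and lines up with the labels. One possible way to guarantee that is to keep only the dates all tickers share; `alignSeries`, the date-to-close input shape, the tickers, and the prices are assumptions for illustration.

```javascript
// Hypothetical helper: keeps only dates that have a close for every ticker.
// Assumes ISO (YYYY-MM-DD) keys, so a string sort is chronological.
function alignSeries(series) {
  const labels = Object.keys(series[0].closes)
    .filter(d => series.every(s => s.closes[d] != null))
    .sort();
  const datasets = series.map(s => ({
    label: s.label,
    data: labels.map(d => s.closes[d]),
    isSubject: s.isSubject
  }));
  return { labels, datasets };
}

// Placeholder data: BBB has no close on the first date, so that date is dropped
const aligned = alignSeries([
  { label: 'AAA', isSubject: true, closes: { '2025-02-17': 49, '2025-02-18': 50, '2025-03-18': 55 } },
  { label: 'BBB', isSubject: false, closes: { '2025-02-18': 200, '2025-03-18': 190 } }
]);
// aligned.labels: ['2025-02-18', '2025-03-18']
```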

### Figure 8: LTM P/E Comparison Chart
- **Type**: Horizontal bar chart
- **Subject company**: Highlighted in navy (#1a1a4e)
- **Competitors**: Light blue (#85c1e9)
- **Sorted**: Descending by P/E
- Shows at a glance whether the company trades at a premium or discount to peers
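
When the multiple is calculated rather than pulled directly, a common definition is price divided by the sum of the last four quarters of diluted EPS. A minimal sketch under that assumption; `ltmPE`, the tickers, and the values are hypothetical, and dropping loss-making peers is a choice made here, not a template rule.

```javascript
// Hypothetical helper: LTM P/E to 1 decimal place, or null when not meaningful.
// Assumes quarterlyEps is ordered oldest first.
function ltmPE(price, quarterlyEps) {
  if (quarterlyEps.length < 4) return null;
  const ltmEps = quarterlyEps.slice(-4).reduce((sum, e) => sum + e, 0);
  return ltmEps > 0 ? Math.round((price / ltmEps) * 10) / 10 : null;
}

// Placeholder peers; CCC has negative LTM EPS and is excluded from the chart input
const companies = [
  { label: 'AAA', pe: ltmPE(100, [1, 1, 1, 1]), isSubject: true },       // 25
  { label: 'BBB', pe: ltmPE(60, [0.5, 0.5, 1, 1]), isSubject: false },   // 20
  { label: 'CCC', pe: ltmPE(30, [-1, -1, 0.5, 0.5]), isSubject: false }  // null
].filter(c => c.pe !== null);
```

No sorting is needed here because `createPEChart` sorts by P/E itself.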

### Figure 8: Competitor Comparison Table
- HTML table with the `highlight-row` class on the subject company's row
- Columns: Ticker | Company | Mkt Cap ($B) | LTM P/E | NTM P/E | YTD % | 1-Yr %
- Color-code returns with the `pos`/`neg` classes
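
The two return columns differ only in their base date. A minimal sketch with price-only returns (no dividends), YTD measured from the prior year's last close, and 1-Yr measured from the common base date, which is the first trading date that appears in all tickers' data; both function names and the prices are hypothetical.

```javascript
// Hypothetical helper: most recent close on or before the target ISO date.
function closeOnOrBefore(dates, closes, target) {
  for (let i = dates.length - 1; i >= 0; i--) {
    if (dates[i] <= target) return closes[i];
  }
  return null;
}

// Hypothetical helper: price-only YTD and 1-year returns in %, 1 decimal place.
// Assumes ISO dates in ascending order. All tickers must use the same start and end dates.
function periodReturns(dates, closes, commonBase) {
  const last = dates.length - 1;
  const priorYear = Number(dates[last].slice(0, 4)) - 1;
  const pctFrom = base => (base ? Math.round((closes[last] / base - 1) * 1000) / 10 : null);
  return {
    ytd: pctFrom(closeOnOrBefore(dates, closes, priorYear + '-12-31')),
    oneYear: pctFrom(closeOnOrBefore(dates, closes, commonBase))
  };
}

// Placeholder prices
const returns = periodReturns(['2025-02-18', '2025-12-31', '2026-02-18'], [80, 100, 110], '2025-02-18');
// { ytd: 10, oneYear: 37.5 }
```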

## Formatting Conventions

### Numbers
- Revenue: 1 decimal place for $B (e.g., "$152.3B"), no decimals for $M (e.g., "$4,521M")
- EPS: 2 decimal places (e.g., "$1.47")
- Margins: 1 decimal place with % sign (e.g., "24.5%")
- Growth rates: 1 decimal place with +/- sign (e.g., "+5.2%", "-3.1%")
- Market cap: 1 decimal place for $B (e.g., "$562.1B")
- Stock prices: 2 decimal places (e.g., "$172.35")
- P/E ratios: 1 decimal place with 'x' suffix (e.g., "25.3x")
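
These conventions can be collected into a small set of formatters. A minimal sketch; the `fmt` object and its method names are hypothetical, and placing the minus sign before the dollar sign for negative EPS is an assumption the list does not specify.

```javascript
// Hypothetical formatters for the conventions listed in this section.
const fmt = {
  billions: v => `$${v.toFixed(1)}B`,                            // revenue, market cap
  millions: v => `$${Math.round(v).toLocaleString('en-US')}M`,   // revenue in $M
  dollars: v => `${v < 0 ? '-' : ''}$${Math.abs(v).toFixed(2)}`, // EPS, prices (assumed sign placement)
  margin: v => `${v.toFixed(1)}%`,
  growth: v => {
    const r = Number(v.toFixed(1));  // round first so tiny negatives do not print as "-0.0%"
    return `${r < 0 ? '-' : '+'}${Math.abs(r).toFixed(1)}%`;
  },
  multiple: v => `${v.toFixed(1)}x`
};

fmt.billions(152.3);  // "$152.3B"
fmt.millions(4521);   // "$4,521M"
fmt.growth(-3.1);     // "-3.1%"
```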

### Color Coding
- Positive values: `class="pos"` -- green (#0d7a3e)
- Negative values: `class="neg"` -- red (#c0392b)
- Neutral/flat: `class="neutral"` -- gray (#555)
- Subject company row: `class="highlight-row"` -- light blue background
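
The list does not define "flat". SKILL.md makes color-coding strictly mechanical: the sign of the number determines the class, and zero or N/A is neutral; the `signClass` name is hypothetical.

```javascript
// Hypothetical helper: CSS class for a percentage value.
// The sign determines the class; zero or N/A (null) is neutral.
function signClass(value) {
  if (value > 0) return 'pos';
  if (value < 0) return 'neg';
  return 'neutral';
}

signClass(5.2);    // 'pos'
signClass(-3.1);   // 'neg'
signClass(-0.02);  // 'neg'
signClass(0);      // 'neutral'
```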

### Figure Labels
- Number all figures sequentially: "Figure 1:", "Figure 2:", etc.
- Figures 1-8 are on Pages 3-5 (the Consensus Estimates table on Page 2 is not numbered)
- Include source attribution under every chart and table: "Source: S&P Capital IQ"

### Hyperlinked Claims
- Every factual claim in the report body — numbers AND qualitative statements — must be wrapped in `<a href="#ref-N" class="data-ref">CLAIM TEXT</a>`
- The `ref-N` ID must match a row in the Appendix table
- This applies to: narrative text, bullet points, table cells, blockquotes — anywhere a fact appears
- Chart axis labels and tooltips do NOT need hyperlinks (only report body text)
- Assign reference IDs sequentially (`ref-1`, `ref-2`, ...) as you write the report
- Multiple references to the same underlying claim should share the same ref ID
- For qualitative claims, wrap the key phrase: `<a href="#ref-25" class="data-ref">management flagged tariff headwinds</a>`
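
The sequential-ID and shared-ID rules amount to a lookup keyed by the underlying claim: a new claim takes the next number, and a repeated claim reuses its number. A minimal sketch; `createRefLinker` and the claim keys are hypothetical, and the link text is assumed to be HTML-escaped already.

```javascript
// Hypothetical helper: assigns ref IDs in order of first use.
function createRefLinker() {
  const ids = new Map();  // claim key -> ref number
  return function link(claimKey, text) {
    if (!ids.has(claimKey)) ids.set(claimKey, ids.size + 1);
    // Assumption: text is already HTML-escaped
    return `<a href="#ref-${ids.get(claimKey)}" class="data-ref">${text}</a>`;
  };
}

const link = createRefLinker();
const first = link('revenue-q1-fy24', '$152.3B');                                // ref-1
const second = link('tariff-commentary', 'management flagged tariff headwinds'); // ref-2
const repeat = link('revenue-q1-fy24', '$152.3B');                               // ref-1 again
```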

### Appendix
- **MUST begin with**: `<div class="ai-disclaimer">Analysis is AI-generated — please confirm all outputs</div>`
- The Appendix is the final section of the report, after all figures
- **4 columns**: Ref # | Fact | Value | Source & Derivation
- One row per unique claim referenced in the report (numeric and non-numeric)
- **Every number in the report body must be a clickable `<a href="#ref-N" class="data-ref">` link to its appendix row. No exceptions.**
- Group rows by category: Quarterly Financials, Valuation, Transcript Claims, Estimates & Consensus, News & Analyst Commentary, Stock Performance
- Use subheading rows (`appendix-group` class) to separate groups
- **Source & Derivation column** must include specific, detailed sourcing for EVERY row:
  - For raw S&P data (revenue, EPS, prices, market cap, etc.): `<span class="src-label">S&P Capital IQ</span>` followed by the specific MCP function call with parameters (e.g., `get_financial_line_item_from_identifiers(identifier='WMT', line_item='revenue', period_type='quarterly', period='Q3 FY2026')`). **Never write just "S&P Capital IQ" with no detail.**
  - For calculated values (margins, growth rates, P/E, returns): the full formula with `<a href="#ref-N" class="data-ref">` hyperlinks to each component row (use the `formula` CSS class). **Every number in the formula must be a clickable link to its own appendix row.**
  - For transcript claims: the verbatim excerpt sentence in italics (`excerpt` CSS class) + transcript name with `transcript-ref` class + `key_dev_id`
  - For Kensho results: the key finding (`excerpt` class) + **clickable source URL** as `<a href="[URL]" target="_blank" class="src-url">[Source Title]</a>` + the search query used. **Every Kensho-sourced claim must have a clickable URL to the original source.**
- Source labels use the `src-label` CSS class (bold navy)
- External source URLs use the `src-url` CSS class (blue, underlined, clickable)
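
The match between links and appendix rows can be checked mechanically on the finished HTML. A minimal sketch, assuming each appendix row carries `id="ref-N"` and attributes use double quotes; `checkRefs` and the sample markup are hypothetical.

```javascript
// Hypothetical check: compares linked ref IDs with the IDs defined in the appendix.
// Assumption: rows are marked id="ref-N" with double-quoted attributes.
function checkRefs(html) {
  const collect = re => new Set([...html.matchAll(re)].map(m => m[1]));
  const linked = collect(/href="#(ref-\d+)"/g);
  const defined = collect(/\sid="(ref-\d+)"/g);
  return {
    dangling: [...linked].filter(id => !defined.has(id)),  // link with no appendix row
    unused: [...defined].filter(id => !linked.has(id))     // row that nothing links to
  };
}

// Placeholder markup: ref-3 has no row, and ref-2 is never linked
const report = checkRefs(`
  <p><a href="#ref-1" class="data-ref">$152.3B</a> <a href="#ref-3" class="data-ref">24.0%</a></p>
  <table><tr id="ref-1"></tr><tr id="ref-2"></tr></table>
`);
// { dangling: ['ref-3'], unused: ['ref-2'] }
```

Both lists should be empty. This check does not detect numbers that were never wrapped in a link, so those still need a read-through.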

### Style Rules
- **NO EMOJIS** anywhere in the report. No emoji in headings, tables, chart labels, or body text. This is a professional research document.
- Font: Arial Narrow throughout (body, headings, tables, charts).
- Management quotes: Integrate as `<blockquote>` elements within the executive thesis narrative. Never place them under a separate heading.
- Keep all text concise. Target 4-5 printed pages total (appendix is additional).
