---
name: funding-digest
description: "Generate a polished one-page PowerPoint slide summarizing key takeaways from recent funding rounds and notable capital markets activity across a user's watched sectors or companies. Use this skill when the user asks for a deal flow summary, weekly recap, funding digest, transaction roundup, or capital markets briefing. Triggers on: 'deal flow digest', 'weekly funding recap', 'deal roundup', 'transaction summary this week', 'what happened in [sector] this week', 'capital markets update', or any request to compile recent funding activity into a briefing slide. Produces a professional single-slide PPTX with key takeaways, valuation data, and Capital IQ deal links."
---

**AI DISCLAIMER (MANDATORY):**
You MUST include the following disclaimer text in the PowerPoint footer. This is not optional; the report is incomplete without it:

> **"Analysis is AI-generated — please confirm all outputs"**

**Footer** — At the bottom of the generated slide, as a prominent yellow banner: "Analysis is AI-generated — please confirm all outputs"

---

# Weekly Deal Flow Digest

Generate an analyst-quality **single-slide PowerPoint** that summarizes key takeaways from recent funding rounds across watched sectors or companies, using S&P Global Capital IQ data. Each deal links back to its Capital IQ profile for quick drill-down.

## When to Use

Trigger on any of these patterns:
- "Give me a deal flow digest for this week"
- "Weekly funding recap for [sector]"
- "What deals closed in [sector/companies] recently?"
- "Transaction roundup" or "deal roundup"
- "Capital markets update for my coverage universe"
- "Summarize recent funding activity"
- Any periodic briefing request about deals, raises, or rounds

## Nested Skills

This skill relies on the PPTX skill to produce its one-slide briefing:
- **Read** `/mnt/skills/public/pptx/SKILL.md` before generating the PowerPoint (and its sub-reference `pptxgenjs.md` for creating from scratch)

## Entity Resolution & Tool Robustness

S&P Global's identifier system resolves company names to legal entities. This works well for most companies but has known failure modes that cause empty results. **Apply these rules throughout the workflow to avoid silent data loss.**

### Rule 0: Pre-validate ALL identifiers before querying funding

**Before** calling any funding tools, run every identifier through `get_info_from_identifiers`. This is the cheapest and most reliable way to catch problems early. Check two things in the response:

1. **Did it resolve at all?** If the identifier returns empty/error, the name doesn't exist in S&P Global. Try the alias from `references/sector-seeds.md`, the legal entity name, or the `company_id` directly.
2. **What is the `status` field?** 
   - `"Operating"` → Safe to query for funding rounds.
   - `"Operating Subsidiary"` → The company exists but is owned by a parent. It will return **zero funding rounds**. Note this in the digest as context (e.g., "acquired by [Parent]") but do not query for funding.
   - Any other status (e.g., closed, inactive) → The company is no longer operating. Historical data may exist but no new activity.

**This single pre-validation step prevents the majority of empty-result issues.** Batch all candidates into a single `get_info_from_identifiers` call (it handles large batches well) and triage before proceeding.
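
The triage can be sketched as a small sorting function. Here `results` is a lookup you build from the `get_info_from_identifiers` response: it maps each queried identifier to an object with its `status` field and has no entry when the name did not resolve. `triageIdentifiers` is a hypothetical helper, not an S&P Global tool.

```javascript
// Hypothetical helper: sort validation results into the Rule 0 buckets.
// Input you build: results[id] is { status, ... }, or missing/null if unresolved.
function triageIdentifiers(identifiers, results) {
  const buckets = { operating: [], subsidiary: [], inactive: [], unresolved: [] };
  for (const id of identifiers) {
    const status = results[id]?.status;
    if (!status) {
      buckets.unresolved.push(id); // retry with alias, legal name, or company_id
    } else if (status === "Operating") {
      buckets.operating.push(id); // safe to query for funding rounds
    } else if (status === "Operating Subsidiary") {
      buckets.subsidiary.push(id); // context only, no funding query
    } else {
      buckets.inactive.push(id); // closed, inactive, or any other status
    }
  }
  return buckets;
}
```

The comparison is exact rather than a prefix match, because `"Operating Subsidiary"` also starts with `"Operating"`.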

### Rule 1: Never trust empty results without a fallback

If `get_rounds_of_funding_from_identifiers` returns empty for a company you expect to have data:
1. **Try the legal entity name or company_id.** Brand names usually work, but some don't. See the alias table in `references/sector-seeds.md` for known mismatches. Common pattern: "[Brand] AI" → "[Legal Name], Inc." (e.g., Together AI → "Together Computer, Inc.", Character.ai → "Character Technologies, Inc.", Runway ML → "Runway AI, Inc.").
2. **Verify the company exists in S&P.** If you skipped Rule 0, call `get_info_from_identifiers(identifiers=["Company"])` now — if this also returns empty, the company may be too early-stage or not yet indexed.
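
A minimal sketch of the retry order: brand name first, then the legal name, then the `company_id`. `fetchRounds` is a hypothetical synchronous stand-in for a `get_rounds_of_funding_from_identifiers` call, assumed to return an array of rounds for one identifier. The alias entries are the three mismatches named above.

```javascript
// Known brand -> legal name mismatches (extend from references/sector-seeds.md).
const ALIASES = {
  "Together AI": "Together Computer, Inc.",
  "Character.ai": "Character Technologies, Inc.",
  "Runway ML": "Runway AI, Inc.",
};

// Hypothetical helper: try each identifier until one returns rounds.
// Assumption: fetchRounds(identifier) returns an array (empty if nothing found).
function fetchWithFallback(brand, companyId, fetchRounds) {
  // Drop candidates we do not have (no alias, unknown company_id).
  const candidates = [brand, ALIASES[brand], companyId].filter(Boolean);
  for (const identifier of candidates) {
    const rounds = fetchRounds(identifier);
    if (rounds.length > 0) return { identifier, rounds };
  }
  // Every fallback is exhausted, so "no data" can now be logged.
  return { identifier: null, rounds: [] };
}
```

Returning the identifier that worked makes it easy to reuse it for later calls on the same company.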

### Rule 2: Subsidiaries have no funding rounds

Companies that are divisions or wholly-owned subsidiaries of larger companies (e.g., DeepMind under Alphabet, GitHub under Microsoft, BeReal under Voodoo) will return **zero funding rounds**. Their capital events are tracked at the parent level.

**How to detect:** The `status` field from `get_info_from_identifiers` will show `"Operating Subsidiary"`. The `references/sector-seeds.md` file also flags known subsidiaries with ⚠️ warnings. Skip these for funding queries.

### Rule 3: Use `get_rounds_of_funding_from_identifiers` as the primary tool, not `get_funding_summary_from_identifiers`

The summary tool is faster but less reliable — it can return errors or incomplete data even when detailed rounds exist. Always use the detailed rounds tool as the primary data source. The summary tool is acceptable only for quick aggregate checks (total raised, round count) and should be verified against the rounds tool if results seem low.

### Rule 4: Batch carefully and validate

When processing large company universes (50+ companies), batch in groups of 15–20. After each batch, check for companies that returned empty results and run them through the fallback steps in Rule 1 before moving on.
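
One way to sketch the batch-then-check loop is with two hypothetical helpers. `roundsById` is an object you build from each batch's results, mapping each identifier to its array of rounds.

```javascript
// Hypothetical helper: split a list into batches of at most `size` items.
function chunk(items, size = 20) {
  const batches = [];
  for (let i = 0; i < items.length; i += size) {
    batches.push(items.slice(i, i + size));
  }
  return batches;
}

// Hypothetical helper: list identifiers that need the Rule 1 fallback.
// Input you build: roundsById maps identifier -> array of rounds.
function findEmpty(batch, roundsById) {
  // Covers both an empty array and an identifier missing from roundsById.
  return batch.filter((id) => (roundsById[id] ?? []).length === 0);
}
```

Iterating over the batch rather than over the keys of `roundsById` is what catches companies that have no entry in it.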

### Rule 5: The `role` parameter is critical

- `company_raising_funds` → "What rounds did X raise?" (company perspective)
- `company_investing_in_round_of_funding` → "What did investor Y invest in?" (investor perspective)

Using the wrong role returns empty results silently. For deal flow digests, you almost always want `company_raising_funds`. Only use the investor role when specifically analyzing an investor's portfolio activity.

### Rule 6: Identifier resolution is case-insensitive but spelling-sensitive

S&P Global handles case variations ("openai" = "OpenAI") but is strict on spelling and punctuation. "Character AI" may fail where "Character.ai" succeeds. When in doubt, use the `company_id` (e.g., `C_1829047235`), which is guaranteed to resolve.

## Workflow

### Step 1: Establish Coverage & Period

Determine what the digest should cover. There are two setups:

**Returning user (has a watchlist):**
If the user has previously defined sectors or companies to track, use that list. Check conversation history for prior watchlists.

**New user:**
Ask for:

| Parameter | Default | Notes |
|-----------|---------|-------|
| **Sectors** | *(at least one)* | e.g., "AI, Fintech, Biotech" |
| **Specific companies** | Optional | Supplement sector-level coverage |
| **Time period** | Last 7 days | "This week", "last 2 weeks", "this month" |

Calculate the exact `start_date` and `end_date` from the time period.
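
A minimal sketch of that calculation, with dates computed in UTC and "last 7 days" taken as today plus the six days before it. Both function names are hypothetical.

```javascript
// Format a Date as YYYY-MM-DD in UTC.
const toIsoDate = (date) => date.toISOString().slice(0, 10);

// Hypothetical helper for "last N days": today plus the N - 1 days before it.
function trailingWindow(days, today = new Date()) {
  const start = new Date(today); // copy so the caller's Date is not mutated
  start.setUTCDate(start.getUTCDate() - (days - 1)); // rolls over month boundaries
  return { start_date: toIsoDate(start), end_date: toIsoDate(today) };
}

// Hypothetical helper for "this month": first of the month through today.
function monthToDate(today = new Date()) {
  const start = new Date(Date.UTC(today.getUTCFullYear(), today.getUTCMonth(), 1));
  return { start_date: toIsoDate(start), end_date: toIsoDate(today) };
}
```

`trailingWindow(7)` gives the dates for the default period and `trailingWindow(14)` gives the dates for "last 2 weeks".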

### Step 2: Build the Company Universe

For each sector specified, build a company universe by seeding, validating, expanding, and re-validating:

1. **Seed companies** from domain knowledge (see `references/sector-seeds.md`)
   - Pay attention to the ⚠️ warnings and alias notes in the seeds file — some well-known companies are subsidiaries, have been acquired, or require a specific legal name to resolve.
   - The seeds file includes `company_id` values for known alias mismatches. Use these directly if the brand name fails.

2. **Pre-validate all seeds immediately** (Rule 0):
   ```
   get_info_from_identifiers(identifiers=[all_seeds_for_this_sector])
   ```
   Triage the results into two buckets:
   - ✅ **Resolved & Operating** (`status` = "Operating") → proceed to competitor expansion
   - ❌ **Unresolved, Subsidiary, or Inactive** → retry unresolved names with the alias/legal name from the seeds file; note subsidiaries for context but exclude them from funding queries; drop inactive companies, which will have no new activity

3. **Expand via competitors** (using only the ✅ resolved seeds):
   ```
   get_competitors_from_identifiers(identifiers=[resolved_seeds], competitor_source="all")
   ```

4. **Validate expanded universe:**
   ```
   get_info_from_identifiers(identifiers=[new_competitors])
   ```
   Apply the same triage. Filter by `simple_industry` matching the target sector. Drop any unresolved names or subsidiaries.

If the user provides specific companies, add those directly but still run them through the pre-validation triage. Never skip validation — even well-known brand names can fail silently.

Keep the universe manageable — aim for 15–40 **resolved, operating** companies per sector. For a multi-sector digest, this might total 50–100+ companies.
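
The merge of validated seeds and competitors could look like the sketch below. It assumes `info` maps each competitor name to its `get_info_from_identifiers` record (with `status` and `simple_industry`) and that a sector corresponds to a single `simple_industry` value; `buildUniverse` is a hypothetical helper.

```javascript
// Hypothetical helper: merge validated seeds with qualifying competitors.
// Assumption: info[name] is { status, simple_industry }, or missing if unresolved.
function buildUniverse(seeds, competitors, info, targetIndustry, maxSize = 40) {
  const universe = new Set(seeds); // a Set drops names returned more than once
  for (const name of competitors) {
    if (universe.size >= maxSize) break; // stay within the per-sector cap
    const record = info[name];
    if (record?.status === "Operating" && record.simple_industry === targetIndustry) {
      universe.add(name);
    }
  }
  return [...universe];
}
```

Deduplicating on names misses cases where a brand name and a legal name point at the same entity; keying the set on `company_id` avoids that when the IDs are available.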

### Step 3: Pull Funding Rounds

For all companies in the universe:

```
get_rounds_of_funding_from_identifiers(
    identifiers=[batch],
    role="company_raising_funds",
    start_date="YYYY-MM-DD",
    end_date="YYYY-MM-DD"
)
```

Process in batches of 15–20 if the universe is large.

**After each batch, identify companies with empty results.** For any company expected to have activity:
1. Retry with the legal entity name or alternate identifier (see Entity Resolution rules above).
2. Log the company as "no data" only after exhausting fallbacks.

Collect all `transaction_id` values from successful results, then enrich with detailed round info:

```
get_rounds_of_funding_info_from_transaction_ids(
    transaction_ids=[all_funding_ids]
)
```

Pass ALL transaction IDs in a single call (or a small number of calls) rather than one call per transaction; the tool handles batches efficiently.

**Extract the following from each round (critical for the slide):**
- `transaction_id` — needed for the Capital IQ deal link
- **Announcement date** — when the round was publicly announced
- **Close date** — when the round officially closed
- Amount raised
- **Pre-money valuation** (if disclosed)
- **Post-money valuation** (if disclosed)
- Lead investors
- Round type (Series A, B, C, etc.)
- Security terms
- Advisors
- Pricing trend (up-round / down-round / flat)

> **Dates are required.** The announcement and close dates must always appear in the final slide's deal table. If only one date is available, show it and mark the other as "—".

### Step 4: Pull Company Context for Notable Deals

For any company involved in a significant deal (large round, notable valuation shift), get a brief description:

```
get_company_summary_from_identifiers(identifiers=[notable_companies])
```

This adds context to the narrative (e.g., "The company, an AI infrastructure startup founded in 2021, is expanding into...").

### Step 5: Identify Highlights & Trends

Before designing the slide, analyze the data to surface the story:

**Flag as "Notable":**
- Rounds ≥ $100M
- Down rounds (pricing trend = down)
- New unicorns (post-money valuation crossing $1B)
- Significant valuation jumps (post-money ≥ 2x the last known valuation)
- Repeat raisers (same company raising again within 6 months)
- Unusually large investor syndicates
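
These criteria can be sketched as a single check per round. The field names (`amount`, `postMoney`, `pricingTrend`, `announced`, `investors`) are hypothetical, amounts are assumed to be in $M, six months is approximated as 183 days, and the syndicate threshold of 10 investors is an assumed value.

```javascript
const MS_PER_DAY = 24 * 60 * 60 * 1000;
const LARGE_SYNDICATE = 10; // assumed threshold for "unusually large"

// Hypothetical helper. Assumption: amounts in $M, dates as YYYY-MM-DD,
// and `prior` is the company's previous round (null if unknown).
function notableFlags(round, prior = null) {
  const flags = [];
  const post = round.postMoney;
  const priorPost = prior?.postMoney;

  if (round.amount >= 100) flags.push("large round");
  if (round.pricingTrend === "down") flags.push("down round");
  // "Crossing" $1B requires a known prior valuation below $1B.
  if (post >= 1000 && priorPost != null && priorPost < 1000) flags.push("new unicorn");
  if (priorPost > 0 && post >= 2 * priorPost) flags.push("valuation jump");
  if (prior?.announced) {
    const days = (new Date(round.announced) - new Date(prior.announced)) / MS_PER_DAY;
    if (days <= 183) flags.push("repeat raiser"); // roughly six months
  }
  if ((round.investors ?? []).length >= LARGE_SYNDICATE) flags.push("large syndicate");
  return flags;
}
```

When the prior valuation is undisclosed, the sketch skips the unicorn and valuation-jump flags rather than guessing.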

**Identify Trends:**
- Total capital deployed this period vs. a typical period (if historical data is available)
- Which sub-sectors are hottest (most rounds, most capital)
- Round stage distribution (is early-stage or late-stage dominating?)
- Most active investors across the digest
- Geographic concentration
- Valuation trends (are pre-money valuations compressing or expanding?)
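
Most of these trends are sums or frequency counts over the enriched rounds. A minimal sketch covering total capital, stage distribution, and most active investors, with hypothetical field names (`amount` in $M, `roundType`, `investors`):

```javascript
// Count occurrences and return [value, count] pairs, most frequent first.
function rankCounts(values) {
  const counts = new Map();
  for (const value of values) counts.set(value, (counts.get(value) ?? 0) + 1);
  return [...counts].sort((a, b) => b[1] - a[1]);
}

// Hypothetical helper. Assumption: each round has amount ($M, may be
// undisclosed), roundType, and an optional investors array.
function summarizeTrends(rounds) {
  return {
    // Undisclosed amounts count as 0, so the total is a lower bound.
    totalRaised: rounds.reduce((sum, r) => sum + (r.amount ?? 0), 0),
    byStage: rankCounts(rounds.map((r) => r.roundType)),
    topInvestors: rankCounts(rounds.flatMap((r) => r.investors ?? [])).slice(0, 3),
  };
}
```

The same `rankCounts` function works for sub-sector and geographic concentration if those fields are attached to each round.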

**Select Key Takeaways (3–5):**
Distill the most important signals into 3–5 concise bullet-style takeaways. These are the centerpiece of the slide. Each takeaway should be one sentence, punchy, and data-backed.

Examples:
- "AI sector raised $2.4B across 8 rounds (3x the prior week), led by an $800M mega-round from [Company] at a $12B post-money valuation."
- "[Company] closed a $200M Series D at $3.5B pre-money, up from $1.8B in its Series C — signaling strong demand for AI developer tools."
- "Down-round activity ticked up: 2 of 6 late-stage rounds priced below prior valuations."

### Step 6: Generate Company Logos

For each company featured in the key takeaways or notable deals, generate a logo using a two-tier local pipeline. **Do not use Clearbit** (`logo.clearbit.com`) — it is deprecated and consistently fails. External logo CDNs (Brandfetch, logo.dev, Google Favicons) require API keys or are blocked by network restrictions. Instead, use the following approach:

#### Tier 1: `simple-icons` npm Package (3,300+ Brand SVGs, No Network Required)

The `simple-icons` package bundles high-quality SVG icons for thousands of well-known brands. It works entirely offline — no API keys, no network calls. Install it alongside `sharp` for SVG → PNG conversion:

```bash
npm install simple-icons sharp
```

**Lookup strategy:**

```javascript
const si = require('simple-icons');
const sharp = require('sharp');

// Find an icon by exact title match (case-insensitive)
function findSimpleIcon(companyName) {
    // Try exact match first
    for (const [key, val] of Object.entries(si)) {
        if (!key.startsWith('si') || !val || !val.title) continue;
        if (val.title.toLowerCase() === companyName.toLowerCase()) return val;
    }
    // Try without common suffixes (AI, Inc., Corp.)
    const stripped = companyName.replace(/\s*(AI|Inc\.?|Corp\.?|Ltd\.?)$/i, '').trim();
    if (stripped !== companyName) {
        for (const [key, val] of Object.entries(si)) {
            if (!key.startsWith('si') || !val || !val.title) continue;
            if (val.title.toLowerCase() === stripped.toLowerCase()) return val;
        }
    }
    return null;
}

// Convert SVG to PNG with the brand's official color
async function simpleIconToPng(icon, outputPath) {
    const coloredSvg = icon.svg.replace('<svg', `<svg fill="#${icon.hex}"`);
    await sharp(Buffer.from(coloredSvg))
        .resize(128, 128, { fit: 'contain', background: { r: 255, g: 255, b: 255, alpha: 0 } })
        .png()
        .toFile(outputPath);
}
```

**Coverage:** ~43% of typical deal flow companies (strong for major tech brands like Stripe, Anthropic, Databricks, Snowflake, Discord, Shopify, SpaceX, Mistral AI, Hugging Face; weaker for niche fintech, biotech, or early-stage companies).

#### Tier 2: Initial-Based Fallback via `sharp` (100% Coverage)

For companies not found in `simple-icons`, generate a clean initial-based logo as a PNG:

```javascript
async function generateInitialLogo(companyName, outputPath) {
    const initial = companyName.charAt(0).toUpperCase();
    const svg = `
    <svg width="128" height="128" xmlns="http://www.w3.org/2000/svg">
        <circle cx="64" cy="64" r="64" fill="#BDBDBD"/>
        <text x="64" y="64" font-family="Arial, Helvetica, sans-serif"
              font-size="56" font-weight="bold" fill="#FFFFFF"
              text-anchor="middle" dominant-baseline="central">${initial}</text>
    </svg>`;
    await sharp(Buffer.from(svg)).png().toFile(outputPath);
}
```

#### Complete Pipeline

```javascript
async function fetchLogo(companyName, outputDir) {
    const fileName = companyName.toLowerCase().replace(/[\s.]+/g, '-') + '.png';
    const outPath = path.join(outputDir, fileName);

    // Tier 1: Try simple-icons
    const icon = findSimpleIcon(companyName);
    if (icon) {
        await simpleIconToPng(icon, outPath);
        return { path: outPath, source: 'simple-icons' };
    }

    // Tier 2: Generate initial-based fallback
    await generateInitialLogo(companyName, outPath);
    return { path: outPath, source: 'initial-fallback' };
}
```

**Logo guidelines:**
- Save all logos to `/home/claude/logos/[company-name].png`
- All logos are 128×128 PNG with transparent backgrounds
- On the slide, display logos at 0.35"–0.5" tall — they're accents, not focal points
- Initial-fallback circles use gray (`BDBDBD`) fill with white text — consistent with the monochrome palette
- Never mix logo styles randomly — if most companies resolve to brand icons, the few fallbacks should blend in naturally

### Step 7: Generate the One-Page PPTX

Read `/mnt/skills/public/pptx/SKILL.md` and `/mnt/skills/public/pptx/pptxgenjs.md` before creating the slide.

Create a **single-slide** PowerPoint using `pptxgenjs`. The slide should be information-dense but visually clean: think "executive dashboard," not "wall of text."

#### Slide Layout

```
┌─────────────────────────────────────────────────────────────┐
│  DEAL FLOW DIGEST                                           │
│  [Period] · [Sectors]                           [Date]      │
├─────────────────────────────────────────────────────────────┤
│                                                             │
│  ┌─────────┐  ┌─────────┐  ┌─────────┐  ┌─────────┐       │
│  │  $X.XB  │  │  N      │  │  $X.XB  │  │  $X.XB  │       │
│  │ Raised  │  │ Rounds  │  │ Avg Pre │  │ Largest │       │
│  └─────────┘  └─────────┘  └─────────┘  └─────────┘       │
│                                                             │
│  KEY TAKEAWAYS                                              │
│  ─────────────────────────────────────────────────          │
│  [Logo] Takeaway 1 text goes here...                        │
│  [Logo] Takeaway 2 text goes here...                        │
│  [Logo] Takeaway 3 text goes here...                        │
│  [Logo] Takeaway 4 text goes here...                        │
│                                                             │
│  TOP DEALS                                                  │
│  ┌──────────────────────────────────────────────────────────┐│
│  │Company│Type │Announced│Closed│Amount│Pre-$│Post-$│Lead│🔗││
│  │───────│─────│─────────│──────│──────│─────│──────│────│──││
│  │ ...   │ ... │  ...    │ ...  │ ...  │ ... │ ...  │... │🔗││
│  └──────────────────────────────────────────────────────────┘│
│                                                             │
│  [Footer: Deal Flow Digest · Sources: S&P Global Capital IQ]│
│  [Footer: AI Disclaimer]                                    │
└─────────────────────────────────────────────────────────────┘
```

#### Design Specifications

**Color philosophy: Minimal, monochrome-first.** The slide should feel like a high-end financial brief — black, white, and gray dominate. Color is used **only** where it carries meaning (e.g., a red indicator for a down round, a green indicator for a standout metric) or where the reader would naturally expect it (company logos). Never use color for purely decorative purposes like background fills, accent bars, or gradient effects.

**Color palette — Monochrome Executive:**
- Primary background: `FFFFFF` (white) — clean, open slide background
- Header bar: `1A1A1A` (near-black) — strong contrast for the title region
- Primary text: `1A1A1A` (near-black) — all body text, stat numbers, takeaways
- Secondary text: `6B6B6B` (medium gray) — labels, captions, footer, date stamps
- Borders & dividers: `D0D0D0` (light gray) — subtle structural lines, card outlines, table borders
- Card backgrounds: `F5F5F5` (off-white / very light gray) — stat card fills, alternating table rows
- Link text: `2B5797` (muted blue) — Capital IQ deal links in the table (the only blue on the slide)
- **Semantic color (sparingly):**
  - Down rounds or negative signals: `C0392B` (muted red) — use only as a small dot, tag, or single-word highlight, never as a fill or background
  - Standout positive metrics (new unicorn, outsized round): `2E7D32` (muted green) — same minimal usage: a dot, a small tag, or a single highlighted number
  - If no data points warrant a color indicator, **use no color at all**. A fully monochrome slide is perfectly correct.

**Typography:**
- Title: 28–32pt, bold, white on near-black header bar
- Stat numbers: 36–44pt, bold, near-black
- Stat labels: 10–12pt, medium gray (`6B6B6B`)
- Takeaway text: 12–14pt, near-black, left-aligned
- Table text: 9–11pt, near-black with gray (`6B6B6B`) for secondary columns
- Link text: 9–10pt, muted blue (`2B5797`)
- Footer: 8pt, medium gray

**Stat Cards (top row):**
- 4 key metrics as large-number callouts: Total Raised, # Rounds, Avg Pre-Money Valuation, Largest Round
- Each in a card with `F5F5F5` fill and a thin `D0D0D0` border — no shadow, no color fills
- If a stat is surprising or extreme (e.g., 3x normal volume, a record deal), a small colored dot or underline may be placed next to that single number — otherwise keep fully monochrome
- If pre-money valuations are mostly undisclosed, substitute with a different metric (e.g., Median Round Size, # New Unicorns)
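
The substitution rule for the third card might look like this sketch. It reads "mostly undisclosed" as fewer than half of the rounds disclosing a pre-money figure, which is an assumption, as are the field names (`preMoney`, `amount`, both in $M).

```javascript
// Hypothetical helper: pick the label and value for the valuation stat card.
// Assumption: "mostly undisclosed" means fewer than half the rounds disclose.
function valuationCard(rounds) {
  const disclosed = rounds.map((r) => r.preMoney).filter((v) => v != null);
  if (disclosed.length > 0 && disclosed.length * 2 >= rounds.length) {
    const total = disclosed.reduce((sum, v) => sum + v, 0);
    return { label: "Avg Pre-Money", value: total / disclosed.length };
  }

  // Fall back to the median round size; sort numerically, not as strings.
  const amounts = rounds.map((r) => r.amount).filter((v) => v != null).sort((a, b) => a - b);
  if (amounts.length === 0) return { label: "Median Round Size", value: null };
  const mid = Math.floor(amounts.length / 2);
  const median = amounts.length % 2 ? amounts[mid] : (amounts[mid - 1] + amounts[mid]) / 2;
  return { label: "Median Round Size", value: median };
}
```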

**Key Takeaways (middle section):**
- 3–5 one-line takeaways, each prefixed with the relevant company logo (small, ~0.35" tall)
- If no logo is available, use a **gray circle** with the company initial in white, not a colored circle
- Left-aligned, with enough spacing to breathe
- Down-round or negative takeaways may use a small red dot prefix; otherwise no color
- Include valuation context where available (e.g., "at a $5B post-money valuation")

**Top Deals Table (bottom section):**
- Compact table showing the 4–6 most notable deals
- Columns: Company, Type (Series X), Announced (date), Closed (date), Amount ($M), Pre-Money ($M), Post-Money ($M), Lead Investor, Deal Link
- **Announced** and **Closed** columns show dates in `MMM DD` format (e.g., "Jan 15"). These columns are required and must always be present. If a date is not available, show "—".
- The **Deal Link** column contains a clickable "View →" text linking to Capital IQ:
  ```
  https://www.capitaliq.spglobal.com/web/client?#offering/capitalOfferingProfile?id=<transaction_id>
  ```
  where `<transaction_id>` is the `transaction_id` from `get_rounds_of_funding_from_identifiers`.
- If pre-money or post-money valuation is not disclosed, show "—" in that cell
- Header row with near-black (`1A1A1A`) fill and white text; alternating rows in `F5F5F5` and `FFFFFF`
- **Center the table horizontally** on the slide. Calculate the table's total width, then set `x` so it is centered within the slide width: `x = (slideWidth - tableWidth) / 2`. For the 13.33"-wide 16:9 layout (`LAYOUT_WIDE` in pptxgenjs), a 12"-wide table uses `x = 0.67`. Never left-align the table to the slide edge.
- Keep it tight — this is a reference, not the focal point
- No colored fills in table cells. If a deal is a down round, a small red text tag "(↓ down)" may appear next to the amount — that is the only permitted color in the table.
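
A sketch of the cell formatting rules above: `MMM DD` dates, the dash placeholder for missing values, and the red down-round tag. It assumes dates arrive as `YYYY-MM-DD` strings and amounts in $M; the helper names and the `amount` and `pricingTrend` fields are hypothetical.

```javascript
const MISSING = "\u2014"; // placeholder dash for undisclosed values
const MONTHS = ["Jan", "Feb", "Mar", "Apr", "May", "Jun",
                "Jul", "Aug", "Sep", "Oct", "Nov", "Dec"];

// Assumption: iso is "YYYY-MM-DD". Splitting the string avoids time zone shifts.
function formatDate(iso) {
  if (!iso) return MISSING;
  const [, month, day] = iso.split("-");
  return `${MONTHS[Number(month) - 1]} ${day}`;
}

// Assumption: value is in $M. Adds thousands separators, at most one decimal.
function formatMillions(value) {
  if (value == null) return MISSING;
  return value.toLocaleString("en-US", { maximumFractionDigits: 1 });
}

// Build the Amount cell as text runs so only the tag is colored red.
function amountCell(deal) {
  const runs = [{ text: formatMillions(deal.amount) }];
  if (deal.pricingTrend === "down") {
    runs.push({ text: " (↓ down)", options: { color: "C0392B" } });
  }
  return { text: runs };
}
```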

**Deal Link Implementation (pptxgenjs):**
In pptxgenjs, hyperlinks are added to table cells using the `options.hyperlink` property on the cell object:
```javascript
// Returns a table cell with the Capital IQ deal link for one transaction
function dealLinkCell(transactionId) {
  return {
    text: "View →",
    options: {
      hyperlink: {
        url: `https://www.capitaliq.spglobal.com/web/client?#offering/capitalOfferingProfile?id=${transactionId}`
      },
      color: "2B5797",
      fontSize: 9,
      fontFace: "Arial"
    }
  };
}
```

**Table Centering (pptxgenjs):**
Always center the deal table on the slide. Calculate the x position dynamically:
```javascript
const SLIDE_W = 13.33; // 16:9 slide width
const TABLE_W = 12.5;  // total table width (sum of all column widths)
const TABLE_X = (SLIDE_W - TABLE_W) / 2; // ≈ 0.42"

slide.addTable(tableRows, {
  x: TABLE_X,
  y: tableY,
  w: TABLE_W,
  colW: [1.8, 0.9, 0.9, 0.9, 1.0, 1.1, 1.2, 1.6, 0.7], // Company, Type, Announced, Closed, Amount, Pre-$, Post-$, Lead, Link
  // ... other options
});
```
Adjust `colW` values as needed, but always recompute `TABLE_X` from `(SLIDE_W - sum(colW)) / 2` to keep the table centered.

**Footer:**
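- Small text in medium gray: "Deal Flow Digest · [Period] · Sources: S&P Global Capital IQ · Generated [Date]"
- Below it, the mandatory AI disclaimer (exact text at the top of this file) as a prominent yellow banner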
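
A minimal sketch of the footer line plus the mandatory yellow disclaimer banner, using `slide.addText`. The yellow shade (`FFD54F`), the heights, and the 9pt banner size are assumptions, the default dimensions assume a 13.33" × 7.5" slide, and `addFooter` is a hypothetical helper.

```javascript
const DISCLAIMER = "Analysis is AI-generated \u2014 please confirm all outputs";

// Hypothetical helper: `slide` is a pptxgenjs slide; sizes are in inches.
function addFooter(slide, period, generated, slideW = 13.33, slideH = 7.5) {
  const bannerH = 0.3;  // assumed banner height
  const sourceH = 0.25; // assumed source line height

  // Gray source line, placed directly above the banner.
  slide.addText(
    `Deal Flow Digest · ${period} · Sources: S&P Global Capital IQ · Generated ${generated}`,
    { x: 0, y: slideH - bannerH - sourceH, w: slideW, h: sourceH,
      fontSize: 8, color: "6B6B6B", align: "center", valign: "middle" }
  );

  // Full-width yellow banner flush with the bottom edge (shade is assumed).
  slide.addText(DISCLAIMER, {
    x: 0, y: slideH - bannerH, w: slideW, h: bannerH,
    fill: { color: "FFD54F" }, color: "1A1A1A",
    fontSize: 9, bold: true, align: "center", valign: "middle",
  });
}
```

Positioning both elements from the bottom edge keeps them in place if the content above changes height.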

**General color rules (enforce strictly):**
- Company logos are the only "full color" elements on the slide — they appear as-is from the source.
- Deal links use muted blue (`2B5797`) — this is the only non-monochrome text color besides semantic red/green.
- Outside of logos and links, the slide should look correct printed on a black-and-white printer.
- Never apply color to backgrounds, accent bars, decorative shapes, or section dividers.
- When in doubt, leave it gray.

#### Code Structure

```javascript
const pptxgen = require("pptxgenjs");
const pres = new pptxgen();
pres.layout = "LAYOUT_16x9";
pres.title = "Deal Flow Digest";

const slide = pres.addSlide();
const SLIDE_W = 13.33; // 16:9 slide width in inches

// 1. Dark header bar with title and period
// 2. Stat cards row (4 cards: Total Raised, # Rounds, Avg Pre-Money, Largest Round)
// 3. Key takeaways section with logos (include valuation context)
// 4. Top deals table with Announced, Closed, Pre-Money, Post-Money columns and Capital IQ deal links
//    - Center the table: x = (SLIDE_W - tableWidth) / 2
// 5. Footer line and the mandatory yellow AI disclaimer banner

pres.writeFile({ fileName: "/home/claude/deal-flow-digest.pptx" });
```

Use factory functions (not shared option objects) for shadows and other repeated styles, per the pptxgenjs pitfalls guidance.
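
For example, a stat card style can come from a factory so that no two shapes share an options object, which protects later calls if the library modifies the options it receives. The card size, border width, and positions below are assumed values, and `cardStyle` is a hypothetical helper.

```javascript
// Hypothetical factory: every call builds fresh objects, including nested ones.
function cardStyle(x, y) {
  return {
    x, y, w: 2.9, h: 1.1, // assumed card size in inches
    fill: { color: "F5F5F5" },
    line: { color: "D0D0D0", width: 0.75 }, // assumed thin border, in points
  };
}

// Four evenly spaced cards: assumed left margin 0.42" and 3.2" pitch.
const cardOptions = [0, 1, 2, 3].map((i) => cardStyle(0.42 + i * 3.2, 1.2));
```

Each entry can then be passed to `slide.addShape(pres.ShapeType.rect, options)`. Spreading a shared object (`{ ...base, x }`) is not equivalent, because the nested `fill` and `line` objects would still be shared.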

### Step 8: QA the Slide

Follow the QA process from the PPTX skill:

1. **Content QA:** `python -m markitdown deal-flow-digest.pptx` — verify all text, numbers, company names, valuation figures, and deal links are correct
2. **Visual QA:** Convert to image and inspect:
   ```bash
   python /mnt/skills/public/pptx/scripts/office/soffice.py --headless --convert-to pdf deal-flow-digest.pptx
   pdftoppm -jpeg -r 200 deal-flow-digest.pdf slide
   ```
   Check for overlapping elements, text overflow, alignment issues, low-contrast text, logo sizing problems, and that deal link text is visible.
3. **Link QA:** Verify that the Capital IQ URLs in the table are correctly formatted with the right transaction IDs.
4. **Fix and re-verify** — at least one fix-and-verify cycle before declaring done.
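
The Link QA step can be partly automated. This sketch assumes the table URLs have already been collected into an array and checks only format and ID membership; it does not confirm that the page loads. `findBadLinks` is a hypothetical helper.

```javascript
const LINK_PREFIX =
  "https://www.capitaliq.spglobal.com/web/client?#offering/capitalOfferingProfile?id=";

// Hypothetical helper: return URLs with the wrong prefix or an unknown ID.
function findBadLinks(urls, transactionIds) {
  const known = new Set(transactionIds.map(String)); // compare IDs as strings
  return urls.filter(
    (url) => !url.startsWith(LINK_PREFIX) || !known.has(url.slice(LINK_PREFIX.length))
  );
}
```

This also catches links ending in `id=undefined`, the usual result of a missing `transaction_id`.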

### Step 9: Present Results

1. Copy the final `.pptx` to `/mnt/user-data/outputs/`
2. Use `present_files` to share the slide
3. Provide a 2–3 sentence summary in the chat reply:
   - "Your digest covers X rounds totaling $Y raised across [sectors]."
   - Call out the single most notable deal and its valuation
   - Flag any concerning trends (down rounds, valuation compression, etc.)

## Error Handling

### Entity Resolution Failures
- **Empty results for a known company:** First check `get_info_from_identifiers` — if that fails, try the alias from `references/sector-seeds.md` or the `company_id` directly. Common brand→legal mismatches: Together AI → "Together Computer, Inc.", Character.ai → "Character Technologies, Inc.", Runway ML → "Runway AI, Inc.".
- **Subsidiary companies:** DeepMind, GitHub, Instagram, WhatsApp, YouTube, BeReal, etc. are subsidiaries — they have zero independent funding rounds. Note these as "acquired/subsidiary" in context but do not report them as "no activity."
- **Defunct companies:** Companies like Convoy (shut down Oct 2023) still resolve in S&P Global but will never have new activity. The `references/sector-seeds.md` file flags these — check it before including a company.
- **`get_funding_summary_from_identifiers` errors or returns zeros:** Fall back to `get_rounds_of_funding_from_identifiers` — the summary tool is less reliable. Never rely on the summary tool as the sole data source.
- **Wrong `role` parameter:** If investor-perspective queries return empty, verify you're using `company_investing_in_round_of_funding`, not `company_raising_funds` (and vice versa).

### Data Quality Issues
- **No activity in period:** If a sector had zero funding rounds, note this explicitly on the slide ("No transactions recorded in [Sector] during the period") — absence of activity is itself informative.
- **Sparse valuation data:** If pre-money and post-money valuations are undisclosed for most transactions, note the data limitation in a footer annotation and use "—" in the table. Adjust the stat card to show a different metric (e.g., Median Round Size) instead of Avg Pre-Money.
- **Logo retrieval failures:** The `simple-icons` npm package provides ~43% coverage for typical deal flow companies. For the remainder, use the `sharp`-generated initial-based fallback. Keep a consistent icon style — don't mix random approaches. If `simple-icons` or `sharp` fail to install, fall back to pptxgenjs shape-based initials (gray ellipse + white text overlay) which require no external dependencies.
- **Too many deals for one slide:** If there are more than 6 notable deals, show the top 6 in the table and add a footnote: "+N additional deals not shown." Prioritize by deal size.
- **Large universes:** For multi-sector digests with 100+ companies, batch all API calls in groups of 15–20. Prioritize depth on notable deals over completeness on minor ones.
- **Stale seeds:** If competitor expansion returns very few results for a sector, the seed companies may be too niche. Broaden by adding 2–3 more well-known names and re-expanding.
- **Invalid transaction IDs for links:** If a `transaction_id` from the funding tool doesn't produce a valid Capital IQ URL, omit the link cell for that row rather than including a broken link.
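
The "too many deals" rule above can be sketched as a sort and a slice. `selectTopDeals` and the `amount` field are hypothetical, and ranking undisclosed amounts last is an assumption.

```javascript
// Hypothetical helper: keep the largest deals and build the overflow footnote.
function selectTopDeals(deals, limit = 6) {
  // Copy before sorting; undisclosed amounts rank last (assumed policy).
  const ranked = [...deals].sort((a, b) => (b.amount ?? -1) - (a.amount ?? -1));
  const hidden = Math.max(0, ranked.length - limit);
  return {
    shown: ranked.slice(0, limit),
    footnote: hidden > 0 ? `+${hidden} additional deals not shown.` : null,
  };
}
```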

## Example Prompts

- "Give me a weekly deal flow digest for AI and fintech"
- "Summarize this week's funding in biotech"
- "Deal roundup for my coverage — cybersecurity, cloud infrastructure, and dev tools — last 2 weeks"
- "What happened in venture this week across all sectors I follow?"
- "Quick deal flow slide for climate tech this month"