# Sector Seed Companies Reference

When the user specifies a sector but no specific companies, use these seed lists to bootstrap the company universe. The lists are starting points only: always expand them with `get_competitors_from_identifiers` and validate the results with `get_info_from_identifiers`.

> **All seeds below have been validated against S&P Global's identifier system.** If a seed fails to resolve, try its alias (listed in parentheses or in the Identifier Alias Reference table) before dropping it.
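
The seed, expand, and validate flow can be sketched roughly as follows. This is a minimal sketch, not the skill's actual implementation. It assumes hypothetical wrappers `get_info` (around `get_info_from_identifiers`, returning an empty dict when nothing resolves) and `get_competitors` (around `get_competitors_from_identifiers`, returning a list of names). The `build_universe` helper and the stub data are also made up for illustration.

```python
from typing import Callable

# Assumed wrapper shapes (hypothetical, not the tools' documented signatures).
GetInfo = Callable[[str], dict]
GetCompetitors = Callable[[str], list[str]]


def build_universe(
    seeds: list[str],
    aliases: dict[str, str],
    get_info: GetInfo,
    get_competitors: GetCompetitors,
) -> list[str]:
    """Hypothetical helper: resolve seeds, then add validated competitors."""
    resolved: list[str] = []
    for seed in seeds:
        # Try the seed name first, then its alias; drop the seed if neither resolves.
        for candidate in (seed, aliases.get(seed)):
            if candidate and get_info(candidate):
                resolved.append(candidate)
                break

    universe = list(resolved)
    for name in resolved:
        for competitor in get_competitors(name):
            # Keep a competitor only if it is new and passes validation.
            if competitor not in universe and get_info(competitor):
                universe.append(competitor)
    return universe


# Stub data standing in for tool responses (placeholder values only).
KNOWN = {"OpenAI", "Runway AI, Inc.", "Example Co A"}
COMPETITORS = {"OpenAI": ["Example Co A", "Example Co B"]}

universe = build_universe(
    seeds=["OpenAI", "Runway ML"],
    aliases={"Runway ML": "Runway AI, Inc."},
    get_info=lambda name: {"name": name} if name in KNOWN else {},
    get_competitors=lambda name: COMPETITORS.get(name, []),
)
print(universe)
```

The sketch expands only one level out from the seeds, which keeps the universe close to the requested sector.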

## Technology / Software

### AI / Machine Learning
Seeds: OpenAI, Anthropic, Databricks, Scale AI, Cohere, Hugging Face, Mistral AI, xAI, Perplexity AI, Runway ML (alias: "Runway AI, Inc."), Together AI (alias: "Together Computer, Inc."), Character.ai (alias: "Character Technologies, Inc."), Groq, Stability AI, Aleph Alpha, Magic AI

⚠️ **Excluded (do not use as seeds):**
- *Inflection AI*: Core team absorbed by Microsoft (Mar 2024). Historical rounds exist, but there is no new activity.
- *Adept AI*: Largely absorbed by Amazon (2024). Historical rounds exist, but there is no new activity.
- *DeepMind*: Subsidiary of Alphabet. No independent funding rounds.
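
Aliases such as "Runway AI, Inc." contain commas, so splitting a `Seeds:` line on commas would break those entries apart. One possible way to read these lines programmatically is sketched here, assuming every alias follows the `(alias: "...")` form used in the AI list. The `parse_seeds` helper is hypothetical.

```python
import re
from typing import Optional

# Assumption: each entry is a name, optionally followed by (alias: "Legal Name").
SEED_PATTERN = re.compile(r'\s*([^,(]+?)\s*(?:\(alias: "([^"]+)"\))?\s*(?:,|$)')


def parse_seeds(line: str) -> dict[str, Optional[str]]:
    """Hypothetical helper: map each seed name to its alias, or None if it has none."""
    body = line.strip().removeprefix("Seeds:")
    # findall yields an empty string for a missing alias, so convert it to None.
    return {name: alias or None for name, alias in SEED_PATTERN.findall(body)}


seeds = parse_seeds('Seeds: OpenAI, Runway ML (alias: "Runway AI, Inc."), Groq')
print(seeds)
```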

### Cybersecurity
Seeds: CrowdStrike, Palo Alto Networks, Wiz, Snyk, SentinelOne, Abnormal Security, Netskope

### Cloud Infrastructure / DevTools
Seeds: Snowflake, HashiCorp, Datadog, Confluent, Vercel, Supabase, PlanetScale

### Fintech
Seeds: Stripe, Plaid, Brex, Ramp, Mercury, Affirm, Marqeta, Navan

### Vertical SaaS
Seeds: ServiceTitan, Toast, Procore, Veeva Systems, Blend Labs

## Healthcare / Life Sciences

### Biotech / Pharma
Seeds: Moderna, BioNTech, Recursion Pharmaceuticals, Tempus AI, Insitro, AbCellera

### Digital Health
Seeds: Teladoc, Hims & Hers, Ro, Noom, Color Health

⚠️ **Excluded (do not use as seeds):**
- *Cerebral*: Still operating but has faced significant regulatory issues; include only if the user specifically requests it.

### Medical Devices
Seeds: Intuitive Surgical, Butterfly Network, Outset Medical

⚠️ **Excluded (do not use as seeds):**
- *Shockwave Medical*: Acquired by Johnson & Johnson (May 2024). Now a subsidiary with no independent funding rounds.

## Energy / Climate

### Climate Tech
Seeds: Redwood Materials, Form Energy, Commonwealth Fusion, Sila Nanotechnologies, Climeworks

### Clean Energy
Seeds: Enphase Energy, First Solar, Rivian, QuantumScape, Sunnova

## Consumer

### E-Commerce / Marketplace
Seeds: Shopify, Faire, Whatnot, Fanatics

⚠️ **Excluded (do not use as seeds):**
- *Temu (PDD Holdings)* — PDD Holdings is a massive public conglomerate; its funding activity is captured via equity markets, not venture rounds.

### Consumer Social / Media
Seeds: Discord, Reddit, Substack

⚠️ **Excluded (do not use as seeds):**
- *BeReal*: Acquired by Voodoo (Jun 2024). Now a subsidiary with no independent funding rounds.
- *Lemon8*: The brand name "Lemon8" resolves in S&P Global to a small Dutch company (Lemon8 B.V.), **not** the ByteDance social media app. ByteDance's apps are subsidiaries and do not have independent funding rounds.

## Industrials / Logistics

### Logistics / Supply Chain
Seeds: Flexport, Samsara, Project44, FourKites

⚠️ **Excluded (do not use as seeds):**
- *Convoy*: Shut down operations (Oct 2023). The identifier still resolves and historical rounds are available, but no new activity will appear.

### Robotics / Automation
Seeds: Figure AI, Agility Robotics, Locus Robotics, Symbotic, Covariant

### Space / Aerospace
Seeds: SpaceX, Relativity Space, Rocket Lab, Planet Labs, Astra

## Identifier Alias Reference

Some well-known brand names don't match the legal entity names S&P Global uses. If `get_info_from_identifiers` returns empty results for a brand name, retry with its legal name:

| Brand Name | S&P Global Legal Name | company_id |
|---|---|---|
| Together AI | Together Computer, Inc. | C_1860042219 |
| Character.ai | Character Technologies, Inc. | C_1829047235 |
| Runway ML | Runway AI, Inc. | C_633706980 |
| Adept AI | Adept AI Labs Inc. | C_1780739313 |
| xAI | X.AI LLC | C_1863863313 |

> **Tip:** When a brand name fails, call `get_info_from_identifiers` with the legal name. If that also fails, use the `company_id` directly as the identifier as a last resort. If nothing resolves, the company may not be indexed yet.
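
The lookup order (brand name, then legal name, then `company_id`) can be sketched with the values from the alias table. This is a minimal sketch, assuming a hypothetical `get_info` wrapper around `get_info_from_identifiers` that takes one identifier and returns an empty dict on a miss. The `resolve_identifier` helper and the stub lookup are illustrative only.

```python
from typing import Callable, Optional

# Brand name -> (legal name, company_id), copied from the alias table.
ALIASES = {
    "Together AI": ("Together Computer, Inc.", "C_1860042219"),
    "Character.ai": ("Character Technologies, Inc.", "C_1829047235"),
    "Runway ML": ("Runway AI, Inc.", "C_633706980"),
    "Adept AI": ("Adept AI Labs Inc.", "C_1780739313"),
    "xAI": ("X.AI LLC", "C_1863863313"),
}


def resolve_identifier(brand: str, get_info: Callable[[str], dict]) -> Optional[str]:
    """Hypothetical helper: return the first identifier that resolves, else None."""
    # Brands missing from the table get a single attempt with the brand name.
    for identifier in (brand, *ALIASES.get(brand, ())):
        # Assumption: get_info returns an empty dict when nothing resolves.
        if get_info(identifier):
            return identifier
    # None suggests the company may not be indexed yet.
    return None


def stub_get_info(identifier: str) -> dict:
    """Placeholder lookup that resolves only two identifiers."""
    return {"id": identifier} if identifier in {"X.AI LLC", "C_633706980"} else {}


print(resolve_identifier("xAI", stub_get_info))        # X.AI LLC
print(resolve_identifier("Runway ML", stub_get_info))  # C_633706980
```

Returning the identifier that worked, rather than the brand name, lets later tool calls reuse it without repeating the fallback.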

## Notes

- These lists skew toward US-based companies. When filtering by geography (Europe, Asia, etc.), the competitor expansion step is especially important, because the seeds alone include few companies from those regions.
- For niche sub-sectors not listed here, ask the user for 2–3 example companies to use as seeds.
- Always validate that seeds are still active and relevant; companies pivot, merge, or shut down.
- **Refresh cadence:** Review these seeds quarterly. AI sector seeds in particular change rapidly because of acquisitions and new entrants.
- Companies marked as subsidiaries or acquired will still resolve in `get_info_from_identifiers` (status = "Operating Subsidiary") but will return zero funding rounds. Skip them for funding queries.
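
The subsidiary check can be applied as a filter before any funding query. This sketch reads each validated record's `status` value, which is "Operating" for operating companies and "Operating Subsidiary" for subsidiaries; the `funding_query_targets` helper is hypothetical.

```python
SUBSIDIARY_STATUS = "Operating Subsidiary"


def funding_query_targets(records: dict[str, dict]) -> list[str]:
    """Hypothetical helper: keep resolved companies that are not subsidiaries."""
    return [
        name
        for name, record in records.items()
        # An empty record means the name did not resolve,
        # and the status is stored under the "status" key.
        if record and record.get("status") != SUBSIDIARY_STATUS
    ]


# Placeholder records.
records = {
    "Butterfly Network": {"status": "Operating"},
    "Shockwave Medical": {"status": SUBSIDIARY_STATUS},
    "Example Unresolved Co": {},
}
print(funding_query_targets(records))  # ['Butterfly Network']
```

A status check alone may not catch companies such as Convoy or Inflection AI, which have historical rounds but no new activity, so the per-sector exclusion lists still apply.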
