---
name: tear-sheet
description: "Generate professional company tear sheets using S&P Capital IQ data via the Kensho LLM-ready API MCP server. Use this skill whenever the user asks for a tear sheet, company one-pager, company profile, fact sheet, company snapshot, or company overview document — especially when they mention a specific company name or ticker. Also trigger when users ask for equity research summaries, M&A company profiles, corporate development target profiles, sales/BD meeting prep documents, or any concise single-company financial summary. This skill supports four audience types: equity research, investment banking/M&A, corporate development, and sales/business development. If the user doesn't specify an audience, ask. Works for both public and private companies."
---

# Financial Tear Sheet Generator

Generate audience-specific company tear sheets by pulling live data from S&P Capital IQ via the S&P Global MCP tools and formatting the result as a professional Word document.

## Style Configuration

These are sensible defaults. To customize for your firm's brand, modify this section — common changes include swapping the color palette, changing the font (Calibri is standard at many banks), and updating the disclaimer text.

**Colors:**
- Primary (header banner background, section header text): #1F3864
- Accent (signature section highlights): #2E75B6
- Table header row fill: #D6E4F0
- Table alternating row fill: #F2F2F2
- Table borders: #CCCCCC
- Header banner text: #FFFFFF

**Typography (sizes in half-points for docx-js):**
- Font family: Arial
- Company name: 18pt bold (size: 36)
- Section headers: 11pt bold (size: 22), Primary color
- Body text: 9pt (size: 18)
- Table text: 8.5pt (size: 17)
- Footer/disclaimer: 7pt italic (size: 14)
- Per-template overrides are specified in each reference file's Formatting Notes.

**Company Header Banner:**
- The header is a navy (#1F3864) banner spanning the full page width with company name in white.
- **Below the banner, key-value pairs MUST be rendered in a two-column borderless table spanning the full page width.** Left column: company identifiers (ticker, HQ, founded, employees, sector). Right column: financial identifiers (market cap, EV, stock price, shares outstanding). Each cell contains a bold label and regular-weight value on the same line (e.g., "**Market Cap** $124.7B"). Do not left-justify all fields in a single column — this wastes horizontal space and looks unprofessional. The two-column spread is the single most important visual signal that distinguishes a professional tear sheet from a default document.
  - **Implementation:** Create a 2-column table with `borders: none` and `shading: none` on all cells. Set column widths to 50% each. Place left-column fields (ticker, HQ, founded, employees) as separate paragraphs in the left cell. Place right-column fields (market cap, EV, stock price, shares outstanding) in the right cell. Each field is a single paragraph: bold run for the label, regular run for the value.
  - The specific fields in each column vary by audience — see the reference file's header spec. The principle is always: spread across the page, not clumped left.
- **Do not use a bordered table for the header key-value block.** Bordered tables are reserved for financial data only.
- Key metrics in the header (market cap, EV, stock price) should be displayed as inline key-value pairs, not in a separate bordered table.

**Section Headers:**
- Each section header gets a horizontal rule (thin line, #CCCCCC, 0.5pt) directly beneath it to create clean visual separation between sections.
- **Render the rule as a bottom border on the header paragraph itself** — do not insert a separate paragraph element for the rule. A separate paragraph adds its own before/after spacing and causes excessive whitespace below section titles.
- **Implementation:** In docx-js, apply a bottom border to the section header paragraph via `paragraph.borders.bottom = { style: BorderStyle.SINGLE, size: 1, color: "CCCCCC" }`. Do not use `doc.addParagraph()` with a separate horizontal rule element. Do not use `thematicBreak`. The border must be on the heading paragraph itself with 0pt spacing after, so the rule sits tight against the header text.
- Spacing: 12pt before the header paragraph, 0pt after the header paragraph, 4pt before the next content element.

**Bullet Formatting:**
- Use a single bullet character (•) for all bulleted content across all tear sheet types. Do not mix •, -, ▸, or numbered lists within or across tear sheets.
- **Synthesis/analysis bullets** (Earnings Highlights, Strategic Fit, Integration Considerations, Conversation Starters): indented block-style formatting with left indent 360 DXA (0.25") and a hanging indent for the bullet character. These should be visually offset from body text — they're interpretive content and should look distinct from data tables and prose paragraphs.
- **Informational bullets** within relationship sections: standard body indent (180 DXA), no hanging indent.
- **Do not apply left-border accents to any bullet sections.** Left-border styling renders inconsistently in docx-js and creates visual artifacts. Use indentation and text size differentiation to distinguish signature sections instead.

**Tables (financial data only):**
- Header row: Table Header Fill (#D6E4F0) with bold dark text
- Body rows: alternating white / Table Alternating Fill (#F2F2F2)
- Borders: Table Border color (#CCCCCC), thin (BorderStyle.SINGLE, size 1)
- Cell padding: top/bottom 40 DXA, left/right 80 DXA
- Right-align all numeric columns
- Always use ShadingType.CLEAR (never SOLID — SOLID causes black backgrounds)

**Layout:**
- US Letter portrait, 0.75" margins (1080 DXA all sides)
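
The style values above mix points, half-points, inches, and DXA. A minimal sketch of the conversions, useful when customizing the defaults (the helper names are hypothetical, not part of docx-js):

```javascript
// Hypothetical helpers. Font sizes are half-points; spacing, indents,
// and margins are DXA (twentieths of a point, 1440 per inch).
const ptToHalfPoints = (pt) => Math.round(pt * 2);
const ptToDxa = (pt) => Math.round(pt * 20);
const inchesToDxa = (inches) => Math.round(inches * 1440);

console.log(ptToHalfPoints(8.5)); // 17 (table text size)
console.log(ptToDxa(12)); // 240 (spacing before a section header)
console.log(inchesToDxa(0.25)); // 360 (synthesis bullet indent)
console.log(inchesToDxa(0.75)); // 1080 (page margins)
```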

**Number formatting:**
- Currency: USD. Use millions unless company revenue > $50B (then billions, one decimal). Label units in column headers (e.g., "Revenue ($M)"), not in individual cells.
- **Table cells: plain numbers with commas, no dollar signs.** Example: a revenue cell shows "4,916" not "$4,916". The column header carries the unit.
- Fiscal years: actual years (FY2022, FY2023, FY2024), never relative labels (FY-2, FY-1).
- Negatives: parentheses, e.g., (2.3%)
- Percentages: one decimal place
- Large numbers: commas as thousands separators
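
One way to apply these number rules before passing strings to a table. This is a sketch: the function names are hypothetical, and it assumes currency inputs are in $M, millions are shown without decimals, and percentages arrive as ratios (0.123, not 12.3).

```javascript
// Hypothetical helper: commas, fixed decimals, parentheses for negatives.
function formatNumber(value, decimals = 0, suffix = "") {
  if (!Number.isFinite(value)) return "N/A";
  const body =
    Math.abs(value).toLocaleString("en-US", {
      minimumFractionDigits: decimals,
      maximumFractionDigits: decimals,
    }) + suffix;
  // Skip the parentheses when a tiny negative rounds to zero.
  return value < 0 && /[1-9]/.test(body) ? `(${body})` : body;
}

// Assumption: the input is a ratio, so 0.123 becomes "12.3%".
function formatPercent(ratio) {
  return Number.isFinite(ratio) ? formatNumber(ratio * 100, 1, "%") : "N/A";
}

// Assumption: revenueM is in millions. Switch to billions above $50B.
function currencyScale(revenueM) {
  return revenueM > 50000
    ? { unit: "$B", divisor: 1000, decimals: 1 }
    : { unit: "$M", divisor: 1, decimals: 0 };
}

console.log(formatNumber(4916)); // 4,916
console.log(formatPercent(-0.023)); // (2.3%)
console.log(`Revenue (${currencyScale(4916).unit})`); // Revenue ($M)
```

Choosing the scale once per company keeps the unit in the column header and out of the cells.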

**Footer (document footer, not inline):**
Place the source attribution and disclaimer in the actual document footer (repeated on every page), not as inline body text at the bottom. The footer is exactly two lines, centered, on every page:
- Line 1: "Data: S&P Capital IQ via Kensho | Analysis: AI-generated | [Month Day, Year]"
- Line 2: "For informational purposes only. Not investment advice."
- Style: 7pt italic, centered, #666666 text color
- This footer text must be identical across all tear sheet types for the same company. Do not vary the wording by audience.
- **This footer is required on every tear sheet, every audience type, every page.** Do not omit it.
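
The `[Month Day, Year]` part of line 1 can be produced as sketched here (`footerDate` is a hypothetical name, and using the machine's local time zone is an assumption):

```javascript
// Hypothetical helper: formats a Date as "Month Day, Year" in local time.
function footerDate(date = new Date()) {
  return date.toLocaleDateString("en-US", {
    month: "long",
    day: "numeric",
    year: "numeric",
  });
}

// Months are zero-indexed, so 1 is February.
console.log(footerDate(new Date(2026, 1, 23))); // February 23, 2026
```

Computing the string once and reusing it keeps the footer identical across tear sheets for the same company.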

## Component Functions

**You MUST use these exact functions to create document elements. Do NOT write custom docx-js styling code.** Copy these functions into your generated Node script and call them. The Style Configuration prose above remains as documentation; these functions are the enforcement mechanism.

```javascript
const docx = require("docx");
const {
  Document, Paragraph, TextRun, Table, TableRow, TableCell,
  WidthType, AlignmentType, BorderStyle, ShadingType,
  Header, Footer, PageNumber, HeadingLevel, TableLayoutType,
  convertInchesToTwip
} = docx;

// ── Color constants ──
const COLORS = {
  PRIMARY: "1F3864",
  ACCENT: "2E75B6",
  TABLE_HEADER_FILL: "D6E4F0",
  TABLE_ALT_ROW: "F2F2F2",
  TABLE_BORDER: "CCCCCC",
  HEADER_TEXT: "FFFFFF",
  FOOTER_TEXT: "666666",
};

const FONT = "Arial";

// ── 1. createHeaderBanner ──
// Returns an array of docx elements: [banner paragraph, key-value table]
function createHeaderBanner(companyName, leftFields, rightFields) {
  // leftFields / rightFields: arrays of { label: string, value: string }
  const banner = new Paragraph({
    children: [
      new TextRun({
        text: companyName,
        bold: true,
        size: 36, // 18pt
        color: COLORS.HEADER_TEXT,
        font: FONT,
      }),
    ],
    shading: { type: ShadingType.CLEAR, color: "auto", fill: COLORS.PRIMARY },
    spacing: { after: 0 },
    alignment: AlignmentType.LEFT,
  });

  function buildCellParagraphs(fields) {
    return fields.map(
      (f) =>
        new Paragraph({
          children: [
            new TextRun({ text: f.label + "  ", bold: true, size: 18, font: FONT }),
            new TextRun({ text: f.value, size: 18, font: FONT }),
          ],
          spacing: { after: 40 },
        })
    );
  }

  const noBorder = { style: BorderStyle.NONE, size: 0, color: "FFFFFF" };
  const noBorders = { top: noBorder, bottom: noBorder, left: noBorder, right: noBorder };
  const noShading = { type: ShadingType.CLEAR, color: "auto", fill: "FFFFFF" };

  const kvTable = new Table({
    rows: [
      new TableRow({
        children: [
          new TableCell({
            children: buildCellParagraphs(leftFields),
            width: { size: 50, type: WidthType.PERCENTAGE },
            borders: noBorders,
            shading: noShading,
          }),
          new TableCell({
            children: buildCellParagraphs(rightFields),
            width: { size: 50, type: WidthType.PERCENTAGE },
            borders: noBorders,
            shading: noShading,
          }),
        ],
      }),
    ],
    width: { size: 100, type: WidthType.PERCENTAGE },
  });

  return [banner, kvTable];
}

// ── 2. createSectionHeader ──
// Returns a single Paragraph with bottom border rule
function createSectionHeader(text) {
  return new Paragraph({
    children: [
      new TextRun({
        text: text,
        bold: true,
        size: 22, // 11pt
        color: COLORS.PRIMARY,
        font: FONT,
      }),
    ],
    spacing: { before: 240, after: 0 }, // 12pt before, 0pt after
    border: {
      bottom: { style: BorderStyle.SINGLE, size: 1, color: COLORS.TABLE_BORDER },
    },
  });
}

// ── 3. createTable ──
// headers: string[], rows: string[][], options: { accentHeader?, fontSize? }
function createTable(headers, rows, options = {}) {
  const fontSize = options.fontSize || 17; // 8.5pt default
  const headerFill = options.accentHeader ? COLORS.ACCENT : COLORS.TABLE_HEADER_FILL;
  const headerTextColor = options.accentHeader ? COLORS.HEADER_TEXT : "000000";

  const cellBorders = {
    top: { style: BorderStyle.SINGLE, size: 1, color: COLORS.TABLE_BORDER },
    bottom: { style: BorderStyle.SINGLE, size: 1, color: COLORS.TABLE_BORDER },
    left: { style: BorderStyle.SINGLE, size: 1, color: COLORS.TABLE_BORDER },
    right: { style: BorderStyle.SINGLE, size: 1, color: COLORS.TABLE_BORDER },
  };

  const cellMargins = { top: 40, bottom: 40, left: 80, right: 80 };

  function isNumeric(val) {
    if (typeof val !== "string") return false;
    const cleaned = val.replace(/[,$%()]/g, "").trim();
    return cleaned !== "" && !isNaN(cleaned);
  }

  // Header row
  const headerRow = new TableRow({
    children: headers.map(
      (h) =>
        new TableCell({
          children: [
            new Paragraph({
              children: [
                new TextRun({
                  text: h,
                  bold: true,
                  size: fontSize,
                  color: headerTextColor,
                  font: FONT,
                }),
              ],
            }),
          ],
          shading: { type: ShadingType.CLEAR, color: "auto", fill: headerFill },
          borders: cellBorders,
          margins: cellMargins,
        })
    ),
  });

  // Data rows with alternating shading
  const dataRows = rows.map((row, rowIdx) => {
    const fill = rowIdx % 2 === 1 ? COLORS.TABLE_ALT_ROW : "FFFFFF";
    return new TableRow({
      children: row.map((cell, colIdx) => {
        const align = colIdx > 0 && isNumeric(cell)
          ? AlignmentType.RIGHT
          : AlignmentType.LEFT;
        return new TableCell({
          children: [
            new Paragraph({
              children: [
                new TextRun({ text: cell, size: fontSize, font: FONT }),
              ],
              alignment: align,
            }),
          ],
          shading: { type: ShadingType.CLEAR, color: "auto", fill: fill },
          borders: cellBorders,
          margins: cellMargins,
        });
      }),
    });
  });

  return new Table({
    rows: [headerRow, ...dataRows],
    width: { size: 100, type: WidthType.PERCENTAGE },
  });
}

// ── 4. createBulletList ──
// items: string[], style: "synthesis" | "informational"
function createBulletList(items, style = "synthesis") {
  const indent =
    style === "synthesis"
      ? { left: 360, hanging: 180 }   // 360 DXA left, hanging indent for bullet
      : { left: 180 };                 // 180 DXA, no hanging

  return items.map(
    (item) =>
      new Paragraph({
        children: [
          new TextRun({ text: "•  ", font: FONT, size: 18 }),
          new TextRun({ text: item, font: FONT, size: 18 }),
        ],
        indent: indent,
        spacing: { after: 60 },
      })
  );
}

// ── 5. createFooter ──
// date: string (e.g., "February 23, 2026")
function createFooter(date) {
  return new Footer({
    children: [
      new Paragraph({
        children: [
          new TextRun({
            text: `Data: S&P Capital IQ via Kensho | Analysis: AI-generated | ${date}`,
            italics: true,
            size: 14, // 7pt
            color: COLORS.FOOTER_TEXT,
            font: FONT,
          }),
        ],
        alignment: AlignmentType.CENTER,
      }),
      new Paragraph({
        children: [
          new TextRun({
            text: "For informational purposes only. Not investment advice.",
            italics: true,
            size: 14,
            color: COLORS.FOOTER_TEXT,
            font: FONT,
          }),
        ],
        alignment: AlignmentType.CENTER,
      }),
    ],
  });
}
```

**Usage in generated scripts:**
1. Copy all functions and constants above into the generated Node.js script
2. Call `createHeaderBanner(...)` instead of manually building banner paragraphs and tables
3. Call `createSectionHeader(...)` for every section title — never manually set paragraph borders
4. Call `createTable(...)` for **all** tabular data — financial summaries, trading comps, M&A activity, relationship tables, funding history, etc. Pass `{ accentHeader: true }` for M&A activity tables (IB/M&A template). For non-numeric tables (e.g., relationships, ownership), the function still works correctly — it only right-aligns cells that contain numeric values.
5. Call `createBulletList(items, "synthesis")` for earnings highlights, strategic fit, integration considerations, and conversation starters
6. Call `createBulletList(items, "informational")` for relationship entries
7. Pass `createFooter(date)` to the Document constructor's `footers.default` property
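
In docx-js, page setup and footers are set on each entry of the `sections` array. A minimal sketch of the options object, assuming a single-section document and the Layout values from the Style Configuration (`buildDocumentOptions` is a hypothetical name):

```javascript
// Hypothetical helper: wraps body elements and the footer in Document options.
function buildDocumentOptions(elements, footer) {
  return {
    sections: [
      {
        properties: {
          page: {
            size: { width: 12240, height: 15840 }, // US Letter portrait, in DXA
            margin: { top: 1080, right: 1080, bottom: 1080, left: 1080 }, // 0.75"
          },
        },
        footers: { default: footer },
        // createHeaderBanner and createBulletList return arrays, so flatten one level.
        children: elements.flat(),
      },
    ],
  };
}
```

A generated script could then call `new Document(buildDocumentOptions(elements, createFooter(date)))` and write the buffer resolved by `docx.Packer.toBuffer(doc)` to disk.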

**What these functions eliminate:**
- Black background tables (enforces `ShadingType.CLEAR` everywhere)
- Separate horizontal rule paragraphs under section headers (enforces `border.bottom` on the paragraph itself)
- Bordered key-value tables in headers (enforces `borders: none`)
- Inconsistent bullet styles (enforces `•` character only)
- Missing footers (provides the exact footer structure)

## Workflow

### Step 1: Identify Inputs

Gather up to four things before proceeding:

1. **Company** — name or ticker. If only a ticker, resolve the full company name with an initial query (e.g., use the company info tool).
2. **Audience** — one of four types:
   - **Equity Research** — for buy-side/sell-side analysts evaluating an investment
   - **IB / M&A** — for bankers profiling a company in transaction context
   - **Corp Dev** — for internal strategic teams evaluating an acquisition target
   - **Sales / BD** — for commercial teams preparing for a client meeting
3. **Comparable companies** (optional) — if the user has specific comps in mind, note them. Otherwise the skill will identify peers from S&P Global data. This matters for Equity Research, IB/M&A, and Corp Dev tear sheets.
4. **Page length preference** (optional) — defaults vary by audience (see below), but the user can override.

If the user doesn't specify an audience, ask.

### Step 2: Read the Audience-Specific Reference

Read the corresponding reference file from this skill's directory:

- Equity Research → `references/equity-research.md`
- IB / M&A → `references/ib-ma.md`
- Corp Dev → `references/corp-dev.md`
- Sales / BD → `references/sales-bd.md`

Each reference defines sections, a query plan, formatting guidance, and page length defaults.

### Step 3: Pull Data via S&P Global MCP

**First:** Create the intermediate file directory:
```bash
mkdir -p /tmp/tear-sheet/
```

Use the **S&P Global** MCP tools (also known as the Kensho LLM-ready API). Claude will have access to structured tools for financial data, company information, market data, consensus estimates, earnings transcripts, M&A transactions, and business relationships. The query plans in each reference file describe what data to retrieve for each section — map these to the appropriate S&P Global tools available in the conversation.

**After each query step, immediately write the retrieved data to the intermediate file(s) specified in the reference file's query plan.** Do not defer writes — data written to disk is protected from context degradation in long conversations.
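
For the CSV files, the write-after-query step might look like this sketch. The helper names are hypothetical; the column lists come from the schemas in the Intermediate File Rule section.

```javascript
const fs = require("fs");
const path = require("path");

// Quote a field only when it contains a comma, quote, or newline.
function csvField(value) {
  const s = String(value ?? "");
  return /[",\n]/.test(s) ? `"${s.replace(/"/g, '""')}"` : s;
}

// Hypothetical helper: append rows, writing the header line on first use.
function appendRows(fileName, columns, rows, dir = "/tmp/tear-sheet") {
  fs.mkdirSync(dir, { recursive: true });
  const file = path.join(dir, fileName);
  const lines = rows.map((row) => columns.map((c) => csvField(row[c])).join(","));
  if (!fs.existsSync(file)) lines.unshift(columns.join(","));
  fs.appendFileSync(file, lines.map((line) => line + "\n").join(""));
  return file;
}
```

For example, `appendRows("financials.csv", ["period", "line_item", "value", "source"], rows)` after each financials query. Because the helper appends, files left over from a different company would need to be cleared first.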

**Query strategy:**
Each reference file includes a query plan with 4-6 data retrieval steps. These are starting points, not rigid constraints. Prioritize data completeness over minimizing calls:

- **Always pull 4 fiscal years of financial data**, even though only 3 years are displayed. The fourth (earliest) year is needed to compute YoY revenue growth for the first displayed year. Without it, the earliest year's growth rate will show "N/A" — which looks like missing data, not a design choice.
- Start by executing the query plan as written, using whichever S&P Global tools match the data needed.
- If a tool call returns incomplete results, try alternative tools or narrower queries. For example, if the company summary doesn't include segment detail, try the segments tool directly.
- If a data point isn't returned after a targeted retry, move on — label it "N/A" or "Not disclosed."
- Never fabricate data. If the tools don't return a number, do not estimate from training knowledge.
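
A small sketch of why the fourth fiscal year matters. The function name, field names, and revenue figures are made up for illustration; the real calculation belongs in Step 3b.

```javascript
// Hypothetical helper: compute YoY growth on the full series, then keep the displayed years.
function displayedGrowth(series, displayYears = 3) {
  const sorted = [...series].sort((a, b) => a.fy - b.fy);
  const withGrowth = sorted.map((row, i) => {
    const prior = sorted[i - 1];
    const hasPrior = prior && prior.fy === row.fy - 1 && prior.revenue;
    return {
      ...row,
      growth: hasPrior ? (row.revenue - prior.revenue) / prior.revenue : null,
    };
  });
  return withGrowth.slice(-displayYears);
}

// Illustrative values only, not real company data.
const fourYears = [
  { fy: 2021, revenue: 100 },
  { fy: 2022, revenue: 110 },
  { fy: 2023, revenue: 132 },
  { fy: 2024, revenue: 165 },
];

console.log(displayedGrowth(fourYears).map((r) => r.growth)); // [ 0.1, 0.2, 0.25 ]
console.log(displayedGrowth(fourYears.slice(1)).map((r) => r.growth)); // [ null, 0.2, 0.25 ]
```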

**User-specified comps:** If the user provided comparable companies, query financials and multiples for each comp explicitly. If no comps were provided, use whatever peer data the tools return, or identify peers from the company's sector using the competitors tool.

**Optional context from the user:** Listen for additional context the user provides naturally. If they mention who the acquirer is ("we're looking at this for our platform"), what they sell ("we sell data analytics to banks"), or who the likely buyers are ("this would be interesting to Salesforce or Microsoft"), incorporate that context into the relevant synthesis sections (Strategic Fit, Conversation Starters, Deal Angle). Don't prompt for this information — just use it if offered.

**Private company handling:**
CIQ includes private company data, so query the same way. However, expect sparser results. When generating for a private company:
- Skip: stock price, 52-week range, beta, stock performance, consensus estimates, trading comps
- Lean into: business overview, relationships, ownership structure, whatever financials are available
- Note "Private Company" prominently in the header
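
These rules can be sketched as a filter over the profile and the section list. The profile keys match `company-profile.txt`; the function name, the `status` key, and the section titles are assumptions to be matched to the reference file in use.

```javascript
// Profile keys that only apply to publicly traded companies.
const MARKET_FIELDS = ["stock_price", "52wk_high", "52wk_low", "beta"];
// Assumed section titles; align these with the audience reference file.
const MARKET_SECTIONS = ["Stock Performance", "Consensus Estimates", "Trading Comps"];

// Hypothetical helper: drop market-only content and add the header label.
function applyPrivateRules(profile, sections) {
  const kept = Object.entries(profile).filter(([key]) => !MARKET_FIELDS.includes(key));
  return {
    profile: { ...Object.fromEntries(kept), status: "Private Company" },
    sections: sections.filter((title) => !MARKET_SECTIONS.includes(title)),
  };
}
```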

### Step 3b: Calculate Derived Metrics

After all data collection is complete and intermediate files are written, compute all derived metrics in a single dedicated pass. This is a calculation-only step — no new MCP queries.

**Read all intermediate files back into context**, then compute:

- **Margins:** Gross Margin %, EBITDA Margin %, FCF Margin %, Operating Margin %
- **Growth rates:** YoY revenue growth, YoY segment revenue growth, YoY EPS growth
- **Efficiency ratios:** FCF Conversion (FCF/EBITDA), R&D as % of Revenue, Capex as % of Revenue
- **Capital structure:** Net Debt (use the tool-returned value per Data Integrity Rule 5; otherwise Total Debt − Cash & Equivalents), Net Debt / EBITDA
- **Segment mix:** Each segment's revenue as % of consolidated total revenue (use consolidated revenue as denominator per Data Integrity Rule 8)
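
A sketch of the single-year metrics (margins, efficiency ratios, capital structure). The function and field names are hypothetical, capex is assumed to be stored as a positive number, and the sample inputs reuse the `calculations.csv` example values from this step.

```javascript
// Returns null when either input is missing or the denominator is zero.
function ratio(num, den) {
  return Number.isFinite(num) && Number.isFinite(den) && den !== 0 ? num / den : null;
}

// Hypothetical helper: fy holds the raw values for one fiscal year.
function deriveMetrics(fy) {
  const hasDebtParts = Number.isFinite(fy.totalDebt) && Number.isFinite(fy.cash);
  // Data Integrity Rule 5: a tool-returned net debt wins over the computed one.
  const netDebt = fy.netDebt ?? (hasDebtParts ? fy.totalDebt - fy.cash : null);
  return {
    grossMargin: ratio(fy.grossProfit, fy.revenue),
    ebitdaMargin: ratio(fy.ebitda, fy.revenue),
    fcfMargin: ratio(fy.fcf, fy.revenue),
    operatingMargin: ratio(fy.operatingIncome, fy.revenue),
    fcfConversion: ratio(fy.fcf, fy.ebitda),
    rdPctRevenue: ratio(fy.rd, fy.revenue),
    capexPctRevenue: ratio(fy.capex, fy.revenue), // assumes positive capex
    netDebt,
    netDebtToEbitda: ratio(netDebt, fy.ebitda),
  };
}

const sample = deriveMetrics({ revenue: 13159, grossProfit: 9524, totalDebt: 4200, cash: 2050 });
console.log(sample.grossMargin.toFixed(3)); // 0.724
console.log(sample.netDebt); // 2150
console.log(sample.ebitdaMargin); // null (no EBITDA supplied, shown as "N/A")
```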

**Validation (moved from Arithmetic Validation):** During this calculation pass, enforce all arithmetic checks:

- **Margin calculations:** Verify EBITDA Margin = EBITDA / Revenue, Gross Margin = Gross Profit / Revenue, etc. If the computed margin doesn't match the raw numbers, use the computation from raw components.
- **Growth rates:** Verify YoY growth = (Current − Prior) / Prior. Don't rely on pre-computed growth rates if you have the underlying values.
- **Segment totals:** If showing revenue by segment, verify segments sum to total revenue (within rounding tolerance). If they don't, omit the total row rather than publishing inconsistent math.
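- **Percentage columns:** Verify "% of Total" columns sum to ~100%. A segment mix can legitimately sum to more than 100% because of intersegment eliminations (Data Integrity Rule 8); in that case omit the total row.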
- **Valuation cross-checks:** If you show both EV and EV/Revenue, verify EV / Revenue ≈ the stated multiple.

If a validation fails: attempt recalculation from raw data. If still inconsistent, flag the metric as "N/A" rather than publishing incorrect numbers. Quiet math errors in a tear sheet destroy credibility.
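
The ratio and segment checks could be sketched as follows. The function names, the tolerances (1% and 0.5%, relative), and the sample numbers are assumptions, since the rules only call for "rounding tolerance".

```javascript
// Relative comparison: is actual within tol of expected?
const closeTo = (actual, expected, tol) =>
  Math.abs(actual - expected) <= tol * Math.abs(expected);

// Hypothetical check for margins and multiples (e.g., EV / Revenue).
// Assumed tolerance: 1% relative.
function checkedRatio(reported, num, den, tol = 0.01) {
  const hasReported = Number.isFinite(reported);
  if (!Number.isFinite(num) || !Number.isFinite(den) || den === 0) {
    return hasReported ? reported : "N/A"; // nothing to recompute from
  }
  const computed = num / den;
  return hasReported && closeTo(reported, computed, tol) ? reported : computed;
}

// Show the segment total row only if segments tie to total revenue.
// Assumed tolerance: 0.5% relative.
function showSegmentTotal(segmentRevenues, totalRevenue, tol = 0.005) {
  const sum = segmentRevenues.reduce((acc, v) => acc + v, 0);
  return closeTo(sum, totalRevenue, tol);
}

// Illustrative values only.
console.log(checkedRatio(0.3, 250, 1000)); // 0.25 (mismatch, recomputed)
console.log(showSegmentTotal([700, 350], 1000)); // false (omit the total row)
```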

**Write results** to `/tmp/tear-sheet/calculations.csv` with columns: `metric,value,formula,components`

Example rows:
```
metric,value,formula,components
gross_margin_fy2024,72.4%,gross_profit/revenue,"9524/13159"
revenue_growth_fy2024,12.3%,(current-prior)/prior,"13159/11716"
net_debt_fy2024,2150,total_debt-cash,"4200-2050"
```

### Step 3c: Verify Data Files

Before generating the document, verify that all intermediate files are present and populated.

**Read each intermediate file** via separate read operations and print a verification summary:

```
=== Tear Sheet Data Verification ===
company-profile.txt: ✓ (12 fields)
financials.csv:      ✓ (36 rows)
segments.csv:        ✓ (8 rows)
valuation.csv:       ✓ (5 rows)
calculations.csv:    ✓ (18 rows)
earnings.txt:        ✓ (populated)
relationships.txt:   ⚠ MISSING
peer-comps.csv:      ✓ (12 rows)
================================
```

**Soft gate:** If any file expected for the current audience type is missing or empty, print a warning but continue. The tear sheet handles missing data with "N/A" labels and skipped sections; the warning makes it visible which data was lost.
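
A minimal sketch of the summary and soft gate. `verifyFiles` is a hypothetical name, the "EMPTY" label is an assumption, and the row count assumes no CSV field contains a newline. It supplements reading each file into context; it does not replace that step.

```javascript
const fs = require("fs");
const path = require("path");

// Hypothetical helper: prints one status line per file, returns the problem files.
function verifyFiles(expected, dir = "/tmp/tear-sheet") {
  const problems = [];
  console.log("=== Tear Sheet Data Verification ===");
  for (const name of expected) {
    const file = path.join(dir, name);
    let status = "⚠ MISSING";
    if (fs.existsSync(file)) {
      const lines = fs.readFileSync(file, "utf8").split(/\r?\n/).filter((l) => l.trim());
      const isCsv = name.endsWith(".csv");
      const count = isCsv ? lines.length - 1 : lines.length; // skip the CSV header line
      if (count <= 0) status = "⚠ EMPTY";
      else status = isCsv ? `✓ (${count} rows)` : "✓ (populated)";
    }
    if (status.startsWith("⚠")) problems.push(name);
    console.log(`${(name + ":").padEnd(21)}${status}`);
  }
  return problems; // soft gate: the caller warns and continues
}
```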

**Critical rule: The files — not your memory of earlier conversation — are the single source of truth for every number in the document.** When generating the DOCX in Step 4, read values from the intermediate files. Do not rely on conversation context for financial data.

### Step 4: Format as DOCX

Read `/mnt/skills/public/docx/SKILL.md` for docx creation mechanics (docx-js via Node). Apply the Style Configuration above plus the section-specific formatting in the reference file.

**Page length defaults (user can override):**
- Equity Research: 1 page (density is the convention)
- IB / M&A: 1-2 pages
- Corp Dev: 1-2 pages
- Sales / BD: 1-2 pages

If content exceeds the target, each reference file specifies which sections to cut first.

**Output filename:** `[CompanyName]_TearSheet_[Audience]_[YYYYMMDD].docx`
Example: `Nvidia_TearSheet_CorpDev_20260220.docx`
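
One way to build that filename. The function name is hypothetical.

```javascript
// Hypothetical helper: [CompanyName]_TearSheet_[Audience]_[YYYYMMDD].docx
function outputFilename(company, audience, date = new Date()) {
  const pad = (n) => String(n).padStart(2, "0");
  const stamp = `${date.getFullYear()}${pad(date.getMonth() + 1)}${pad(date.getDate())}`;
  return `${company}_TearSheet_${audience}_${stamp}.docx`;
}

console.log(outputFilename("Nvidia", "CorpDev", new Date(2026, 1, 20)));
// Nvidia_TearSheet_CorpDev_20260220.docx
```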

Save to `/mnt/user-data/outputs/` and present to the user.

## Data Integrity Rules

These override everything else:
1. **S&P Global tools are the only source for financial data.** Do not fill gaps with training knowledge — it may be stale or wrong.
2. **Label what you can't find.** Use "N/A" or "Not disclosed" rather than omitting a row silently.
3. **Dates matter.** Note the fiscal year end or reporting period. Don't assume calendar year = fiscal year. Market data (stock prices, market cap) should include an "as of" date.
4. **Don't mix reporting periods.** If you have FY2023 revenue and LTM EBITDA, label them distinctly.
5. **Prefer MCP-returned fields over manual computation.** If the S&P Global tools return a pre-computed field (e.g., net debt, EBITDA, FCF), use that value directly rather than computing it from components. Only compute derived metrics manually when the tools do not return the field. This reduces discrepancies.
6. **Ensure consistency across tear sheet types.** If generating multiple tear sheets for the same company (e.g., equity research and IB/M&A in the same session), the same underlying data points must produce identical values across all outputs. Net debt, revenue, EBITDA, margins, and growth rates must match exactly. Do not re-query or re-compute independently per report — reuse the same retrieved values.
7. **Never downgrade known transaction values.** If the M&A tools return a deal value for a transaction, that value must appear in the output. Do not replace a known deal value with "Undisclosed." Use "Undisclosed" only when the tools genuinely return no value for a transaction.
8. **Use consolidated revenue as the denominator for segment percentages.** When computing "% of Total" for segment tables, divide each segment's revenue by consolidated total revenue (as reported on the income statement), not by the sum of segment revenues. The sum of segments often exceeds consolidated revenue due to intersegment eliminations. Using consolidated revenue ensures percentages align with the total revenue figure shown elsewhere in the document.
9. **Always include forward (NTM) multiples when available.** If the tools return both trailing and forward valuation multiples, both must appear in the output. Forward multiples are the primary valuation reference for equity research, IB/M&A, and corp dev audiences. Never show only trailing multiples when forward data is available.
10. **No S&P Global tool returns executive or management data.** Do not populate management names, titles, or biographical details from training data — this violates Rule 1 and produces stale information. If a management section appears in a template, omit it entirely. Ownership structure (institutional holders, insider %, PE sponsor) may be included only if returned by the tools — gate with "data permitting."
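
Rules 7 and 8 can be illustrated with a short sketch. The helper names and all figures are made up; treating an empty CSV cell as "no value returned" is an assumption.

```javascript
// Rule 7 (hypothetical helper): "Undisclosed" only when no value came back.
function dealValueLabel(dealValue) {
  const missing = dealValue === null || dealValue === undefined || dealValue === "";
  return missing ? "Undisclosed" : String(dealValue);
}

// Rule 8 (hypothetical helper): each segment as a percentage of a given denominator.
function segmentMix(segmentRevenues, denominator) {
  return segmentRevenues.map((v) => ((v / denominator) * 100).toFixed(1) + "%");
}

// Illustrative values: segments sum to 1,050 with 50 of intersegment eliminations.
const segmentRevenues = [700, 350];
const consolidatedRevenue = 1000;

console.log(segmentMix(segmentRevenues, consolidatedRevenue)); // [ '70.0%', '35.0%' ] follows Rule 8
console.log(segmentMix(segmentRevenues, 1050)); // [ '66.7%', '33.3%' ] violates Rule 8
```

The first result sums to 105%, but each figure ties to the revenue shown elsewhere in the document.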

## Intermediate File Rule

All data retrieved from MCP tools must be persisted to structured intermediate files before document generation. These files — not conversation context — are the single source of truth for every number in the document.

**Setup:** At the start of Step 3, create the working directory:
```bash
mkdir -p /tmp/tear-sheet/
```

**Write-after-query mandate:** After each MCP query step completes, immediately write the retrieved data to the appropriate intermediate file(s). Do not wait until all queries finish. Each reference file's query plan specifies which file(s) to write after each step.

**File schemas:**

| File | Format | Columns / Structure | Used By |
|---|---|---|---|
| `/tmp/tear-sheet/company-profile.txt` | Key-value text | name, ticker, exchange, HQ, sector, industry, founded, employees, market_cap, enterprise_value, stock_price, 52wk_high, 52wk_low, shares_outstanding, beta, ownership | All |
| `/tmp/tear-sheet/financials.csv` | CSV | `period,line_item,value,source` | All |
| `/tmp/tear-sheet/segments.csv` | CSV | `period,segment_name,revenue,source` | ER, IB, CD |
| `/tmp/tear-sheet/valuation.csv` | CSV | `metric,trailing,forward,source` | ER, IB, CD |
| `/tmp/tear-sheet/consensus.csv` | CSV | `metric,fy_year,value,source` | ER |
| `/tmp/tear-sheet/earnings.txt` | Structured text | Quarter, date, key quotes, guidance, key drivers | ER, IB, Sales |
| `/tmp/tear-sheet/relationships.txt` | Structured text | Customers, suppliers, partners, competitors — each with descriptors | IB, CD, Sales |
| `/tmp/tear-sheet/peer-comps.csv` | CSV | `ticker,metric,value,source` | ER, IB, CD |
| `/tmp/tear-sheet/ma-activity.csv` | CSV | `date,target,deal_value,type,rationale,source` | IB, CD |
| `/tmp/tear-sheet/calculations.csv` | CSV | `metric,value,formula,components` | All (written in Step 3b) |

**Abbreviations:** ER = Equity Research, IB = IB/M&A, CD = Corp Dev, Sales = Sales/BD.

Not every audience type uses every file — the reference files define which query steps apply. Files not relevant to the current audience type need not be created.
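
The "Used By" column can be expressed as a lookup, which is one way to get the list of expected files for Step 3c. The mapping is copied from the table; the names `USED_BY` and `expectedFiles` are hypothetical.

```javascript
const ALL = ["ER", "IB", "CD", "Sales"];

// Hypothetical lookup mirroring the "Used By" column of the schema table.
const USED_BY = {
  "company-profile.txt": ALL,
  "financials.csv": ALL,
  "segments.csv": ["ER", "IB", "CD"],
  "valuation.csv": ["ER", "IB", "CD"],
  "consensus.csv": ["ER"],
  "earnings.txt": ["ER", "IB", "Sales"],
  "relationships.txt": ["IB", "CD", "Sales"],
  "peer-comps.csv": ["ER", "IB", "CD"],
  "ma-activity.csv": ["IB", "CD"],
  "calculations.csv": ALL,
};

// Returns the file names expected for one audience abbreviation.
function expectedFiles(audience) {
  return Object.keys(USED_BY).filter((file) => USED_BY[file].includes(audience));
}

console.log(expectedFiles("Sales").length); // 5
```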

**Raw values only.** Intermediate files store raw values as returned by the tools. Do not pre-compute margins, growth rates, or other derived metrics in these files — that happens in Step 3b.

**Page budget enforcement:** Each reference file specifies a default page length and a numbered cut order. If the rendered document exceeds the target, apply cuts in the order specified — do not attempt to shrink font sizes or margins below the template minimums. The cut order is a strict priority stack: cut section 1 completely before touching section 2.
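
The cut order amounts to a simple loop, sketched here. `applyCuts` is a hypothetical name, the section names are placeholders, and `countPages` is an assumed callback that renders the given sections and returns a page count.

```javascript
// Hypothetical helper: remove whole sections in cut order until the target is met.
function applyCuts(sections, cutOrder, targetPages, countPages) {
  let kept = [...sections];
  for (const name of cutOrder) {
    if (countPages(kept) <= targetPages) break; // within budget, stop cutting
    kept = kept.filter((section) => section !== name);
  }
  return kept;
}

// Stand-in for a real render: pretend two sections fit on each page.
const fakeCount = (kept) => Math.ceil(kept.length / 2);

console.log(applyCuts(["A", "B", "C", "D", "E"], ["E", "D", "C"], 2, fakeCount));
// [ 'A', 'B', 'C', 'D' ]
```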

## Content Quality Rules

11. **Rewrite every narrative section for the audience.** The CIQ company summary is an input, not an output. Each audience type needs a different description: concise and thesis-oriented for equity research, pitchbook prose for IB, product-focused for Corp Dev, plain language for Sales/BD. Never paste the CIQ summary verbatim into any tear sheet.
12. **Differentiate earnings highlights by audience.** The same earnings call produces different takeaways for different readers. Equity research wants segment-level performance and consensus beat/miss. IB wants margin trajectory and strategic commentary. Sales/BD wants strategic themes that create conversation angles. Do not reuse the same bullets across tear sheet types.
13. **Synthesis sections are the differentiator.** Strategic Fit Analysis, Integration Considerations, Conversation Starters, and Business Overview paragraphs are where the tear sheet earns its value. These sections require analytical reasoning that connects data points into a narrative — listing company names without context is not synthesis.
14. **Flag pending divestitures in segment tables.** If a company has announced a pending divestiture of a segment or business unit, add a footnote or parenthetical to the segment table noting the pending transaction (e.g., label the row `Mobility*` with the footnote `*Pending divestiture, expected mid-2026`). For Corp Dev and IB/M&A tear sheets, include a one-line note below the segment table showing pro-forma revenue and revenue mix excluding the divested segment. This helps the reader evaluate the "go-forward" business without doing the math themselves.
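
The pro-forma figures in Rule 14 could be computed as sketched here. The function name and all numbers are made up, and the sketch assumes pro-forma revenue is consolidated revenue minus the divested segment's revenue, ignoring any change in intersegment eliminations.

```javascript
// Hypothetical helper: revenue and mix excluding one divested segment.
function proForma(segments, consolidatedRevenue, divestedName) {
  const divested = segments.find((s) => s.name === divestedName);
  if (!divested) throw new Error(`Unknown segment: ${divestedName}`);
  // Assumption: intersegment eliminations are unchanged by the divestiture.
  const revenue = consolidatedRevenue - divested.revenue;
  const mix = segments
    .filter((s) => s !== divested)
    .map((s) => `${s.name} ${((s.revenue / revenue) * 100).toFixed(1)}%`);
  return { revenue, mix };
}

// Illustrative values only, in $M.
const result = proForma(
  [
    { name: "Segment A", revenue: 500 },
    { name: "Segment B", revenue: 300 },
    { name: "Mobility", revenue: 200 },
  ],
  1000,
  "Mobility"
);

console.log(result.revenue, result.mix.join(", ")); // 800 Segment A 62.5%, Segment B 37.5%
```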

### Arithmetic Validation

**→ Arithmetic validation is enforced in Step 3b (Calculate Derived Metrics).** All margin calculations, growth rates, segment totals, percentage columns, and valuation cross-checks are validated during that calculation pass, before document generation begins. See Step 3b for the full validation checklist.
