# Corporate Development Tear Sheet

## Purpose
A target evaluation profile for an internal Corp Dev team assessing a potential acquisition. Unlike the IB/M&A profile (which tells a strategic *story* for a pitch), this is an analytical document focused on strategic fit: how the target's products, customers, technology, and operations overlap with or complement the acquirer's. The Corp Dev audience already knows their own company — they need to understand the target through the lens of "should we buy this, and what would integration look like?"

**Default page length:** 1-2 pages, with two as the ceiling (see "Page Budget & Cut Order"). Corp Dev teams are comfortable with denser profiles and won't penalize a second page if the content is substantive.

## Query Plan

Start with these queries. Break apart and follow up if results are incomplete.

**Query 1 — Target profile:**
"[Company] business description products services technology platform headquarters founded employees sector industry"
→ Header, Business & Product Overview
→ **Immediately write** to `/tmp/tear-sheet/company-profile.txt`

**Query 2 — Financials:**
"[Company] annual income statement revenue gross profit EBITDA operating income net income capex free cash flow R&D expense total debt cash and equivalents last 4 fiscal years"
→ Financial Summary (pull 4 years and display 3; the earliest year serves only as the base for the first YoY growth figure). R&D is especially important for Corp Dev because it shows the target's investment in IP.
→ **Immediately write** raw values to `/tmp/tear-sheet/financials.csv`
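
The "pull 4, display 3" rule can be sketched as follows. This is a minimal sketch, assuming revenue is held in a dict keyed by integer fiscal year; the function name `yoy_display_window` and the sample figures are hypothetical.

```python
def yoy_display_window(revenue_by_year, display_years=3):
    """Return (year, revenue, growth %) rows for the latest display_years years."""
    rows = []
    for year in sorted(revenue_by_year):
        # Look up the immediately preceding year; a missing or zero base gives None.
        prior = revenue_by_year.get(year - 1)
        growth = round((revenue_by_year[year] / prior - 1) * 100, 1) if prior else None
        rows.append((year, revenue_by_year[year], growth))
    # Slice off the older rows: the earliest year was needed only as a growth base.
    return rows[-display_years:]


# Placeholder figures in $M (assumption, not real data).
sample = {2021: 100.0, 2022: 120.0, 2023: 150.0, 2024: 165.0}
rows = yoy_display_window(sample)
```

With only three years of data, the first displayed year has no base and its growth comes back as `None`, which is why the query asks for four.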

**Query 3 — Segments + customers:**
"[Company] revenue by segment business unit last 2 fiscal years key customers end markets customer concentration"
→ Revenue Mix (need 2 years for YoY growth), Customer Analysis
→ **Immediately write** segment data to `/tmp/tear-sheet/segments.csv` (skip if no segment data returned)

**Query 4 — Relationships + competitive landscape:**
"[Company] key customers suppliers partners competitors business relationships technology vendors"
→ Strategic Fit Analysis, Ecosystem Map
→ **Immediately write** to `/tmp/tear-sheet/relationships.txt`

**Query 5 — Valuation + peers:**
If the user provided specific comps, run this query for each one:
"[Comp company] enterprise value EV/Revenue EV/EBITDA revenue growth EBITDA margin"
Otherwise:
Use the competitors tool to identify 3-5 public peers, then pull EV/Revenue (NTM), EV/EBITDA (NTM), revenue growth %, and EBITDA margin % for each.
In either case, also run: "[Company] enterprise value market capitalization valuation multiples"
→ Valuation Context
→ **Immediately write** company multiples to `/tmp/tear-sheet/valuation.csv`
→ **Immediately write** peer data to `/tmp/tear-sheet/peer-comps.csv`
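
One way to express the peer-selection branch in Query 5 is sketched here. It assumes the competitors tool's output has already been normalized into dicts with `name` and `is_public` keys; that shape and the function name `select_peers` are hypothetical, not the tool's actual schema.

```python
def select_peers(user_comps, competitors, minimum=3, maximum=5):
    """Return (peer names, whether the peer set is large enough)."""
    if user_comps:
        # User-supplied comps take precedence and are used as given.
        return list(user_comps), True
    # Assumed record shape: {"name": str, "is_public": bool}.
    public = [c["name"] for c in competitors if c["is_public"]][:maximum]
    return public, len(public) >= minimum


# Placeholder names (assumption, not real companies).
candidates = [
    {"name": "Peer A", "is_public": True},
    {"name": "Peer B", "is_public": False},
    {"name": "Peer C", "is_public": True},
]
peers, enough = select_peers([], candidates)
```

A `False` flag suggests running a follow-up query, since fewer than three public peers were found.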

**Query 6 — Ownership (data permitting):**
"[Company] ownership structure investors institutional ownership insider ownership"
→ Ownership Snapshot (no separate intermediate file; append to `/tmp/tear-sheet/company-profile.txt` if data is available)
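
The "write immediately, skip if empty" pattern used across the queries might look like the sketch below. The helper names `write_csv` and `append_text` are hypothetical, the column names follow the `financials.csv` schema in SKILL.md (`period,line_item,value,source`), and the demo writes to a temporary directory instead of `/tmp/tear-sheet`.

```python
import csv
import tempfile
from pathlib import Path


def write_csv(directory, filename, rows):
    """Write a list of dicts to CSV; return the path, or None if there is no data."""
    if not rows:
        return None  # e.g., no segment data returned: create no file
    path = Path(directory) / filename
    path.parent.mkdir(parents=True, exist_ok=True)
    with path.open("w", newline="", encoding="utf-8") as f:
        # Column order follows the keys of the first row.
        writer = csv.DictWriter(f, fieldnames=list(rows[0]))
        writer.writeheader()
        writer.writerows(rows)
    return path


def append_text(directory, filename, text):
    """Append text to a file, e.g., ownership notes to company-profile.txt."""
    path = Path(directory) / filename
    path.parent.mkdir(parents=True, exist_ok=True)
    with path.open("a", encoding="utf-8") as f:
        f.write(text + "\n")
    return path


# Placeholder values (not real data).
demo_dir = tempfile.mkdtemp()
written = write_csv(
    demo_dir,
    "financials.csv",
    [{"period": "FY2024", "line_item": "revenue", "value": 165.0, "source": "placeholder"}],
)
skipped = write_csv(demo_dir, "segments.csv", [])
```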

## Sections

Listed in priority order. See "Page Budget & Cut Order" below for explicit cut guidance.

### 1. Company Header
Similar to IB/M&A but adds a "Strategic Relevance" tagline.

| Field | Notes |
|---|---|
| Company name | Large, bold |
| Ticker & Exchange | If public; omit for private |
| HQ Location | |
| Founded / Employees | |
| Enterprise Value | Market cap for public; latest valuation for private |
| Ownership | Public / PE-backed / Founder-led / etc. |
| **Strategic Relevance** | One sentence: why this target is attractive to an acquirer (synthesized from data) |

The "Strategic Relevance" line is unique to Corp Dev. Write from a neutral analytical perspective, not from the target's marketing language. Frame what an acquirer *gets* — not what the target *is*. Good: "Dominant position in commodity price benchmarks with regulatory moat and 70%+ gross margins — a capital-light, high-barrier data asset." Bad: "The world's leading provider of financial data and analytics." The former tells a corp dev team why this is attractive; the latter is a press release.

### 2. Business & Product Overview
**Do not paste the CIQ company summary.** Rewrite in 4-6 sentences (one paragraph, not two) with a product and technology focus — this audience evaluates acquisitions, not investments:
- Core products/services and what problem they solve
- Technology or platform architecture (at a high level)
- Key differentiators and competitive moat
- Customer segments — who buys this and why
- Current strategic direction

Write with an acquirer's lens. The reader is thinking: "How would this fit with what we already have?" The description should make it easy to spot overlaps and complements.

### 3. Revenue Mix & Customer Profile
Two sub-sections:

**a) Revenue by Segment** (if available):

| Segment | Revenue ($M) | % of Total | YoY Growth |
|---|---|---|---|
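
The two computed columns can be derived from the two years of segment data retrieved in Query 3 and the consolidated revenue retrieved in Query 2. This is a sketch assuming one dict per fiscal year mapping segment name to revenue; `segment_rows`, the descending sort, the "N/A" fallback, and the sample figures are assumptions.

```python
def segment_rows(current, prior, consolidated_revenue):
    """Build (segment, revenue, % of total, YoY growth) rows, largest segment first."""
    total = consolidated_revenue
    rows = []
    for name, revenue in sorted(current.items(), key=lambda kv: kv[1], reverse=True):
        base = prior.get(name)
        # A new or renamed segment has no prior-year base; "N/A" is an assumed label.
        growth = f"{(revenue / base - 1) * 100:.1f}%" if base else "N/A"
        rows.append((name, f"{revenue:,.1f}", f"{revenue / total * 100:.1f}%", growth))
    return rows


# Placeholder figures in $M (assumption, not real data).
rows = segment_rows({"Software": 400.0, "Data": 600.0}, {"Data": 500.0}, 1000.0)
```

Here "% of Total" is measured against consolidated revenue (per Data Integrity Rule 8), which can differ from the sum of the segments when a company reports intersegment eliminations.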

**b) Customer Analysis:**
Below the segment table (or in place of it if segments aren't available), write a qualitative paragraph covering:
- Customer concentration: are the top 5 customers >30% of revenue? (Critical for acquisition risk)
- Customer type: enterprise vs. SMB vs. consumer
- Contract structure: subscription vs. transactional vs. license (if known)
- Geographic mix

Customer concentration is the single most important signal here — if the tools return any data on top customers or revenue concentration, highlight it prominently. If data is sparse, write what you can infer from the business description and relationships. Keep this to 2-3 sentences — it's context for the segment table, not a standalone analysis.
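
The top-5 / 30% test can be sketched as below, assuming per-customer revenue figures are available (often they are not). The function name `concentration` and the sample customers are hypothetical.

```python
def concentration(customer_revenue, total_revenue, top_n=5, threshold=0.30):
    """Return (share of revenue from the top_n customers, whether it exceeds threshold)."""
    largest = sorted(customer_revenue.values(), reverse=True)[:top_n]
    share = sum(largest) / total_revenue
    # Strictly greater than, matching the ">30%" wording.
    return share, share > threshold


# Placeholder figures in $M (assumption, not real data).
customers = {"A": 120, "B": 80, "C": 60, "D": 50, "E": 40, "F": 30}
share, flagged = concentration(customers, total_revenue=1000)
```

If fewer than five customers are disclosed, the computed share is only a lower bound, so an unflagged result does not show that concentration is low.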

### 4. Strategic Fit Analysis
**This is the signature section of the Corp Dev tear sheet.** It is required: do not skip it or compress it below 2-3 sentences per bucket. It uses the Business Relationships data from S&P Capital IQ to map overlaps and complements.

Organize as three buckets. **Each bucket must be 2-3 sentences of analytical reasoning, not a list of company names.** Listing "Customers: Microsoft, JPMorgan, Google" without context is useless. Instead, explain *what the overlap or complement means* for an acquisition.

**Customer Overlap:** Do the target's customers also buy from the acquirer (or from others in the acquirer's industry)? Shared customers make cross-selling easier but raise the risk of channel conflict. Name shared relationships and explain the implications.

**Technology / Product Complement:** Does the target fill a gap in the acquirer's portfolio? What does the target's tech stack look like, and who are its technology vendors? If the target already uses the acquirer's technology, explain why that is a strong integration signal.

**Competitive Displacement:** Does the target compete with the acquirer, so that buying it removes a competitor from the market? Name the target's key competitors and explain how the competitive landscape would change post-acquisition.

This section requires synthesis — combine relationship data with the business overview to draw connections. If the user has told you who the acquirer is, tailor to that acquirer. If not, write it generically but still analytically.

**Length discipline:** The 2-3 sentence target per bucket is a hard constraint, not a suggestion. Front-load the insight in each bucket, then support it with one specific data point. Drafts frequently balloon to 5-7 sentences per bucket, which is the primary cause of spillover onto a third page. If a bucket runs past 3 sentences, move the excess detail to Integration Considerations.
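
A rough pre-render check of the sentence limit could look like this sketch. It uses a simple regex heuristic rather than a true sentence tokenizer, and the names `count_sentences` and `out_of_range` are hypothetical.

```python
import re


def count_sentences(text):
    """Heuristic: split at ., !, or ? followed by whitespace and a capital letter."""
    parts = re.split(r"(?<=[.!?])\s+(?=[A-Z])", text.strip())
    return len([p for p in parts if p])


def out_of_range(buckets, low=2, high=3):
    """Return {bucket name: sentence count} for buckets outside the allowed range."""
    counts = {name: count_sentences(text) for name, text in buckets.items()}
    return {name: n for name, n in counts.items() if not low <= n <= high}


# Placeholder drafts (assumption, not real analysis).
draft = {
    "Customer Overlap": "Overlap is high. Cross-sell covers 2.5x the base.",
    "Competitive Displacement": "One. Two. Three. Four.",
}
violations = out_of_range(draft)
```

Decimals such as "2.5x" are not split, but an abbreviation followed by a capitalized word (e.g., "Inc. Chairman") is overcounted, so treat a flag as a prompt to reread the bucket.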

### 5. Financial Summary (3-Year)
Similar to IB/M&A but with added emphasis on R&D and capital efficiency.

| Metric ($M) | FY20XX | FY20XX | FY20XX |
|---|---|---|---|
| Revenue | | | |
| Revenue Growth % | | | |
| Gross Margin % | | | |
| EBITDA | | | |
| EBITDA Margin % | | | |
| R&D Expense | | | |
| R&D as % of Revenue | | | |
| Capex | | | |
| Free Cash Flow | | | |
| FCF Conversion (FCF/EBITDA) | | | |

R&D intensity signals how much of the target's value lies in IP vs. services. FCF conversion hints at integration complexity: low conversion often reflects heavy capex, and capital-intensive businesses tend to be harder to integrate. If R&D expense isn't separately reported, write "Not separately disclosed" in the row rather than "N/A". The absence is itself informative, since it suggests R&D may be embedded in COGS or SG&A.
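
The ratio rows of the table can be computed from the raw Query 2 values. This is a minimal sketch for one fiscal year; the dict keys, the function names, the "NM" (not meaningful) label for a non-positive denominator, and the sample figures are assumptions.

```python
NOT_DISCLOSED = "Not separately disclosed"


def pct(numerator, denominator):
    """Format a ratio as a percentage; "NM" is an assumed label for a denominator <= 0."""
    if denominator <= 0:
        return "NM"
    return f"{numerator / denominator * 100:.1f}%"


def derived_rows(fy):
    """Compute the ratio rows for one fiscal year of raw values ($M)."""
    rd = fy.get("rd_expense")  # None when R&D is not broken out
    return {
        "Gross Margin %": pct(fy["gross_profit"], fy["revenue"]),
        "EBITDA Margin %": pct(fy["ebitda"], fy["revenue"]),
        "R&D as % of Revenue": NOT_DISCLOSED if rd is None else pct(rd, fy["revenue"]),
        "FCF Conversion (FCF/EBITDA)": pct(fy["fcf"], fy["ebitda"]),
    }


# Placeholder figures in $M (assumption, not real data).
rows = derived_rows({"revenue": 500, "gross_profit": 350, "ebitda": 125, "fcf": 100})
```

Testing `rd is None` rather than truthiness keeps a reported R&D expense of zero distinct from an undisclosed one.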

**Capital Structure** (compact sub-table below the financial summary):

| Metric | Value |
|---|---|
| Total Debt | $XXM |
| Cash & Equivalents | $XXM |
| Net Debt | $XXM |
| Net Debt / EBITDA | X.Xx |

Frame this for an acquisition context: below the table, include one sentence interpreting leverage (e.g., "Net debt of $X represents Y.Yx EBITDA leverage, which is manageable for an investment-grade acquirer but would compound leverage in an LBO scenario."). Use the total debt and cash figures already retrieved in Query 2.
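
The last two rows follow from net debt = total debt minus cash and equivalents. The sketch below shows one way to compute them; `capital_structure`, the "Net cash" and "NM" labels, and the sample figures are assumptions.

```python
def capital_structure(total_debt, cash, ebitda):
    """Return (net debt in $M, formatted Net Debt / EBITDA)."""
    net_debt = total_debt - cash
    if net_debt < 0:
        leverage = "Net cash"  # assumed label: cash exceeds debt
    elif ebitda <= 0:
        leverage = "NM"  # assumed label: the ratio is not meaningful
    else:
        leverage = f"{net_debt / ebitda:.1f}x"
    return net_debt, leverage


# Placeholder figures in $M (assumption, not real data).
result = capital_structure(total_debt=900, cash=150, ebitda=300)  # (750, '2.5x')
```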

### 6. Valuation Context
**This section is required for public companies.** Corp Dev teams need market context to frame a potential bid. If the tools return valuation multiples, this section must appear. Do not cut it for space — cut Ownership Snapshot (Section 7) first.

This is not a formal valuation. Corp Dev teams build their own DCFs; this section supplies only the market reference points.

**a) Trading multiples** (if public):

**Peer context is essential, not optional.** If the user provided comps, show each in its own column. If no comps were provided, use the competitors tool to identify 3-5 public peers, then pull EV/Revenue (NTM), EV/EBITDA (NTM), revenue growth %, and EBITDA margin % for each.

| Metric | [Company] | [Peer 1] | [Peer 2] | [Peer 3] | Peer Median |
|---|---|---|---|---|---|
| EV/Revenue (NTM) | | | | | |
| EV/EBITDA (NTM) | | | | | |
| Revenue Growth % | | | | | |
| EBITDA Margin % | | | | | |

A company's multiples in isolation tell a Corp Dev team little. The team needs relative context to judge whether the target is cheap or rich vs. the peer set, and this table is the minimum viable valuation context for a target profile.

If peer multiples are unavailable from the tools, show the company's own multiples and list selected peer names below the table for the reader's reference.
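
For the two multiple rows, the Peer Median column and a "cheap or rich" reading can be sketched as follows. The function name `versus_peers`, the choice to exclude missing and non-positive multiples, and the sample values are assumptions.

```python
from statistics import median


def versus_peers(target_multiple, peer_multiples):
    """Return (peer median, target premium % vs. median), or None if no usable peers."""
    # Assumed filter: drop missing values and non-positive multiples.
    usable = [m for m in peer_multiples if m is not None and m > 0]
    if not usable:
        return None  # fall back to the company's own multiples plus peer names
    mid = median(usable)
    # Positive means a premium to peers; negative means a discount.
    return mid, round((target_multiple / mid - 1) * 100, 1)


# Placeholder EV/EBITDA (NTM) multiples (assumption, not real data).
result = versus_peers(15.0, [10.0, 12.0, None, 15.0])  # (12.0, 25.0)
```

The positive-only filter suits valuation multiples but not the growth and margin rows, where negative values are valid and belong in the median.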

**b) Precedent transactions (data permitting):**
If the M&A tools return recent transactions involving the company's peers or within the same sub-sector, display them:

| Date | Target | Acquirer | EV ($M) | EV/Rev | EV/EBITDA |
|---|---|---|---|---|---|

Frame as context: "Recent transactions in [sub-sector] have valued targets at X–Yx revenue."

If precedent transaction data is not available from the tools, note "Precedent transaction data not available from data source" rather than omitting silently. Do not fabricate precedent multiples.
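
The framing sentence and its fallback note can be produced by one small function, so a range is printed only when returned data supports it. This sketch assumes each deal is a dict with an optional `ev_rev` key; that key, the function name, and the sample deals are hypothetical.

```python
UNAVAILABLE = "Precedent transaction data not available from data source"


def precedent_summary(sub_sector, deals):
    """Return the EV/Revenue range sentence, or the explicit unavailability note."""
    # Use only multiples that were actually returned; gaps are never estimated.
    multiples = [d["ev_rev"] for d in deals if d.get("ev_rev") is not None]
    if not multiples:
        return UNAVAILABLE
    low, high = min(multiples), max(multiples)
    return (f"Recent transactions in {sub_sector} have valued targets at "
            f"{low:.1f}–{high:.1f}x revenue.")


# Placeholder deals (assumption, not real transactions).
sentence = precedent_summary("data services", [{"ev_rev": 6.5}, {}, {"ev_rev": 4.0}])
```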

For private companies, skip trading multiples. Precedent transactions (data permitting) are still useful.

### 7. Ownership Snapshot (data permitting — omit if tools return nothing)
If the tools return ownership data, include a compact block: founder/family control %, PE sponsor details, institutional concentration. Ownership structure directly impacts deal complexity and is relevant for integration considerations.

**Do not include a Management Team table.** No S&P Global tool returns executive data — see Data Integrity Rule 10. Management names from training data will be stale.

### 8. Integration Considerations
**Required section: do not cut.** This is the analytical capstone of the Corp Dev tear sheet. Synthesize observations from everything above into 3-4 substantive bullets:
- **Key risks:** Customer concentration, key-person dependency, technology debt indicators
- **Integration complexity:** Geography (multi-country operations are harder to integrate), employee count, number of products
- **Synergy signals:** Shared customers, complementary products, overlapping technology vendors
- **Open questions:** What would a corp dev team need to diligence before making a bid? Focus on concrete, actionable diligence items — not open-ended strategic questions. Good examples: regulatory approval timeline and jurisdictions, change-of-control provisions in key contracts, key-person retention risk (especially founders/CTOs), customer contract transferability, IP ownership structure, outstanding litigation. Bad examples: "How defensible is X?" or "What is the long-term market opportunity?" — these are analyst questions, not diligence items.

Label clearly as analytical observations, not facts from the data source.

## Page Budget & Cut Order

**Target: 2 pages.** Corp Dev profiles can fill both pages with substantive content, but must not spill onto a third unless the user explicitly requests a longer format. If content exceeds 2 pages, cut in this order, applying each step fully before moving to the next and stopping once the content fits:

1. Ownership Snapshot (section 7) — omit entirely
2. Customer Analysis prose under Revenue Mix (section 3) — reduce to 2 sentences max
3. Valuation Context prose (section 6) — keep peer comp table, cut interpretive paragraph below it
4. Precedent Transactions (section 6b): keep the "not available" note by default; remove the sub-section only if space is critical
5. Capital Structure prose (section 5): keep the table, cut the interpretive sentence below it
6. Strategic Fit Analysis (section 4): tighten each bullet within the 2-3 sentence limit (do not remove the section)

Never cut: Business & Product Overview (2), Financial Summary (5 core table), Integration Considerations (8).
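
The cut order amounts to a simple sequential procedure, sketched below. It assumes length is estimated in lines of text; the step labels, the 120-line budget, and the per-step savings are hypothetical placeholders rather than measured values.

```python
# Short labels for the six steps, in the order listed above.
CUT_ORDER = [
    "ownership_snapshot",
    "customer_analysis_prose",
    "valuation_prose",
    "precedent_transactions",
    "capital_structure_prose",
    "strategic_fit_compression",
]


def plan_cuts(estimated_lines, savings, budget):
    """Apply steps in order until the estimate fits; return (steps applied, fits)."""
    applied = []
    for step in CUT_ORDER:
        if estimated_lines <= budget:
            break  # stop as soon as the draft fits
        estimated_lines -= savings.get(step, 0)  # each step is applied in full
        applied.append(step)
    return applied, estimated_lines <= budget


# Placeholder estimates (assumption): 135 lines against a 120-line budget.
savings = {"ownership_snapshot": 8, "customer_analysis_prose": 3, "valuation_prose": 5}
steps, fits = plan_cuts(135, savings, budget=120)
```

In this example the estimate falls from 135 to 127, 124, and then 119 lines, so the last three steps are never reached.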

## Formatting Notes
- **Strategic Fit Analysis is the centerpiece.** Give it distinctive formatting:
  - Bump text to 9.5pt (size: 19) — slightly larger than standard body text. This section should look like the most important content on the page.
  - Use the standard indented block-style bullets from the global style config (360 DXA left indent).
  - Do not apply left-border accents — they render inconsistently in docx-js.
- Financial Summary should include R&D and FCF conversion prominently.
- Valuation Context with peer comps is required for public companies — do not cut before Ownership Snapshot.
- For private targets, the profile leans heavily on qualitative sections (Business Overview, Strategic Fit, Relationships) — this is expected and still highly valuable.
- Tone: analytical and evaluative, not promotional. This isn't a pitch — it's an assessment.
- **Two-page discipline:** Before rendering, mentally estimate page count. The combination of Strategic Fit (3 long bullets) + Integration Considerations (4 bullets) alone can consume a full page — if so, compress Strategic Fit bullets first.
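
The Strategic Fit sizing values use WordprocessingML units: font size is given in half-points, and indents in DXA (twentieths of a point, 1440 per inch). This small sketch shows the conversions; the function names are hypothetical and are not part of docx-js.

```python
DXA_PER_POINT = 20
DXA_PER_INCH = 1440  # 72 points per inch * 20 DXA per point


def pt_to_half_points(points):
    """Convert a font size in points to the half-point integer used for `size`."""
    return round(points * 2)


def dxa_to_inches(dxa):
    """Convert a DXA measurement to inches."""
    return dxa / DXA_PER_INCH


size = pt_to_half_points(9.5)     # 19
indent_in = dxa_to_inches(360)    # 0.25
indent_pt = 360 / DXA_PER_POINT   # 18.0
```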
