# Equity Research Tear Sheet

## Purpose
A dense snapshot for buy-side or sell-side analysts evaluating an investment, with emphasis on valuation, forward estimates, financial trajectory, and analyst consensus. Every element should support or challenge an investment thesis.

**Default page length:** 1 page. Equity research tear sheets are conventionally single-page — density is the point. If the user requests more space, extend to 2 pages.

## Query Plan

Start with these queries. If results are incomplete, break into narrower follow-ups.

**Query 1 — Profile + market data:**
"[Company] company overview sector industry market capitalization enterprise value stock price 52-week high low shares outstanding beta"
→ Header, Business Description
→ **Immediately write** to `/tmp/tear-sheet/company-profile.txt`

**Query 2 — Historical financials:**
"[Company] annual income statement revenue gross profit EBITDA net income EPS free cash flow total debt cash and equivalents last 4 fiscal years"
→ Financial Summary (pull 4 years; display 3; use the earliest year only for YoY growth computation)
→ **Immediately write** raw values to `/tmp/tear-sheet/financials.csv`

**Query 2b — Segments (if available):**
"[Company] revenue by segment business unit last 2 fiscal years"
→ Revenue & Segment Breakdown (need 2 years for YoY growth). If segment data is unavailable, skip this section — do not leave a blank table.
→ **Immediately write** to `/tmp/tear-sheet/segments.csv` (skip if no segment data returned)

**Query 3 — Valuation + consensus:**
"[Company] P/E EV/EBITDA EV/Revenue valuation multiples consensus revenue EPS estimates analyst recommendations price target"
→ Valuation Snapshot, Consensus Estimates
→ **Immediately write** multiples to `/tmp/tear-sheet/valuation.csv`
→ **Immediately write** estimates to `/tmp/tear-sheet/consensus.csv`

**Query 4 — Earnings:**
"[Company] most recent earnings call key takeaways guidance"
→ Earnings Highlights
→ **Immediately write** to `/tmp/tear-sheet/earnings.txt`

**Query 5 — Stock performance:**
"[Company] stock price return 1 month 3 month 6 month 1 year YTD performance"
→ Stock Performance (no intermediate file — data goes directly into document)

**Query 6 (if user provided comps):**
"[Comp company] market cap EV/Revenue EV/EBITDA revenue growth" — repeat for each comp
→ Peer context for Valuation Snapshot
→ **Immediately write** to `/tmp/tear-sheet/peer-comps.csv`
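
The "immediately write" steps can be sketched as two small helpers. This is a minimal sketch, assuming query results have already been parsed into a list of dicts (for CSV files) or a string (for text files). The names `write_csv` and `write_text` are hypothetical; only the output directory comes from the query plan.

```python
import csv
from pathlib import Path

OUT_DIR = Path("/tmp/tear-sheet")


def write_csv(name, rows, out_dir=OUT_DIR):
    """Hypothetical helper: write a list of dicts; return the path, or None if empty."""
    if not rows:
        return None  # e.g., no segment data returned, so no file is created
    out_dir.mkdir(parents=True, exist_ok=True)
    # Union of keys in first-seen order; keys missing from a row become blank cells.
    fields = list(dict.fromkeys(key for row in rows for key in row))
    path = out_dir / name
    with path.open("w", newline="", encoding="utf-8") as f:
        writer = csv.DictWriter(f, fieldnames=fields)
        writer.writeheader()
        writer.writerows(rows)
    return path


def write_text(name, text, out_dir=OUT_DIR):
    """Hypothetical helper: write free-form results such as earnings notes."""
    out_dir.mkdir(parents=True, exist_ok=True)
    path = out_dir / name
    path.write_text(text, encoding="utf-8")
    return path
```

Calling a helper right after each query keeps the raw values on disk, so later calculations can read from the file instead of relying on recalled figures.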

## Sections

Listed in priority order. If constrained to one page, cut from the bottom.
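
One way to picture the cut-from-the-bottom rule is to drop trailing sections until the rest fits. This is a rough sketch, assuming each section's height can be estimated in some common unit; `fit_sections`, the height estimates, and `capacity` are all hypothetical.

```python
def fit_sections(sections, capacity):
    """Hypothetical helper: sections is a list of (name, height) in priority order."""
    kept = list(sections)
    # Remove the lowest-priority (last) section until the total height fits.
    while kept and sum(height for _, height in kept) > capacity:
        kept.pop()
    return [name for name, _ in kept]
```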

### 1. Company Header
Compact key-value block rendered as a two-column borderless table per the global style config.

- Left column: Ticker (exchange), sector / industry, HQ
- Right column: Stock price, 52-week range, market cap, EV, shares outstanding, beta

### 2. Business Description
2-3 tight sentences. **Rewrite in your own words for an analyst audience**; do not paste the Capital IQ (CIQ) company summary verbatim. The CIQ summary is an input; the output should be concise and thesis-oriented.

For well-known, widely covered companies, assume the analyst already knows the basic business. Lead with what's *changing* (strategic pivots, portfolio reshaping, new growth vectors), not a Wikipedia-style overview. For a Fortune 500 company, for example, don't spend a sentence on "provides financial data to institutions." Instead, write something like: "Reshaping its portfolio toward higher-margin data and analytics businesses, with a pending Mobility spin-off and aggressive AI investment through its Kensho subsidiary."

For lesser-known companies, a brief "what they do" sentence is appropriate before pivoting to the thesis-relevant dynamics.

### 3. Valuation Snapshot
Centerpiece of the equity tear sheet.

| Metric | Trailing | Forward (NTM) |
|---|---|---|
| P/E | | |
| EV/EBITDA | | |
| EV/Revenue | | |
| P/FCF | | |
| Dividend Yield | | |

**Forward multiples are mandatory when available from the tools.** Showing only trailing multiples when forward data exists is a significant gap — analysts value companies on forward earnings. If forward multiples aren't available, show trailing only and note "Fwd estimates N/A."
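
The forward-versus-trailing rule can be sketched as follows. This is a minimal sketch, assuming multiples arrive as dicts keyed by metric name; `valuation_table`, `fmt`, the one-decimal formatting, and the per-cell "N/A" for an individually missing value are assumptions.

```python
METRICS = ["P/E", "EV/EBITDA", "EV/Revenue", "P/FCF", "Dividend Yield"]


def fmt(metric, value):
    """Hypothetical formatter: yield as a percentage, other metrics as 'x' multiples."""
    if value is None:
        return "N/A"  # assumption: mark a missing cell rather than estimating it
    return f"{value:.1f}%" if metric == "Dividend Yield" else f"{value:.1f}x"


def valuation_table(trailing, forward):
    """Hypothetical helper: return (header, rows, note)."""
    if any(forward.get(m) is not None for m in METRICS):
        # Any forward data at all makes the Forward column mandatory.
        rows = [[m, fmt(m, trailing.get(m)), fmt(m, forward.get(m))] for m in METRICS]
        return ["Metric", "Trailing", "Forward (NTM)"], rows, None
    rows = [[m, fmt(m, trailing.get(m))] for m in METRICS]
    return ["Metric", "Trailing"], rows, "Fwd estimates N/A."
```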

If the user provided comparable companies, add a column for each comp, or a single "Peer Median" column when there are 3 or more comps. If the user provided no comps but the tools return peer data, include a Peer Median column. If neither is available, show the company's multiples only.
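
The peer-column decision can be sketched per metric. This is a minimal sketch, assuming comps and tool-returned peers are dicts of `{company: {metric: value}}`; `peer_columns` is a hypothetical name, and skipping peers that lack the metric is an assumption.

```python
from statistics import median


def peer_columns(metric, user_comps, tool_peers):
    """Hypothetical helper: return {column label: value} for one metric."""
    if user_comps and len(user_comps) < 3:
        # One or two user comps: one column per comp.
        return {name: vals.get(metric) for name, vals in user_comps.items()}
    peers = user_comps or tool_peers  # user comps take precedence over tool peers
    if not peers:
        return {}  # no peer context: show the company's multiples only
    # Assumption: peers missing this metric are left out of the median.
    values = [v[metric] for v in peers.values() if v.get(metric) is not None]
    return {"Peer Median": median(values) if values else None}
```

A median is less sensitive than a mean to one comp with an extreme multiple, which matters when the peer set is small.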

### 4. Consensus Estimates
What the Street expects — a key differentiator for this tear sheet type.

**Data availability note:** The depth of consensus data varies by company and coverage. Include whatever the tools return — analyst count, price target, Buy/Hold/Sell distribution — but do not fabricate or estimate any consensus figure. For thinly covered companies, this section may contain only revenue and EPS estimates, which is still valuable.

| Metric | FY[year] Est. | FY[year+1] Est. |
|---|---|---|
| Revenue | | |
| EPS (normalized) | | |
| EBITDA | | |

Use normalized/adjusted EPS where available — GAAP EPS can be distorted by one-time items and is less useful for forward estimates.

Below the main estimates table, include a compact analyst consensus block (if data is available from the tools):

| Analyst Consensus | |
|---|---|
| Mean Price Target | $XXX |
| # of Estimates | XX |
| Buy / Hold / Sell | XX / XX / XX |

If price target or recommendation data is unavailable, omit the analyst consensus block rather than showing empty rows. Do not fabricate these figures.

If consensus data isn't available at all, skip this entire section and note "Consensus estimates not available." Do not estimate.
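
The omission rules for this section can be sketched as one function. This is a minimal sketch, assuming `estimates` maps each metric to a (current FY, next FY) pair and `analyst` holds the optional keys `price_target`, `num_estimates`, and `buy_hold_sell`; these names and `consensus_section` are hypothetical. It reads the rule above literally, so the analyst block requires both a price target and recommendation counts.

```python
def consensus_section(estimates, analyst):
    """Hypothetical helper: return only what the tools supplied; never fill gaps."""
    # Keep metrics that have at least one estimate.
    rows = {m: pair for m, pair in estimates.items() if any(v is not None for v in pair)}

    block = None
    target, recs = analyst.get("price_target"), analyst.get("buy_hold_sell")
    if target is not None and recs is not None:
        block = [("Mean Price Target", f"${target:,.2f}")]
        if analyst.get("num_estimates") is not None:
            block.append(("# of Estimates", str(analyst["num_estimates"])))
        block.append(("Buy / Hold / Sell", " / ".join(str(n) for n in recs)))

    if not rows and block is None:
        return {"note": "Consensus estimates not available."}
    return {"estimates": rows, "analyst_block": block}
```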

### 5. Financial Summary (3-Year)
Dense single table using actual fiscal year labels.

| Metric ($M, except % and per-share) | FY20XX | FY20XX | FY20XX |
|---|---|---|---|
| Revenue | | | |
| Revenue Growth % | | | |
| Gross Margin % | | | |
| EBITDA | | | |
| EBITDA Margin % | | | |
| Net Income | | | |
| EPS (Diluted) | | | |
| Free Cash Flow | | | |
| Net Debt | | | |

Compute derived metrics (growth %, margins) from raw data rather than querying separately.
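
The derived rows can be computed from the four fiscal years pulled in Query 2. This is a minimal sketch, assuming one dict per year, ordered oldest first; the field names (`fy`, `revenue`, `gross_profit`, `ebitda`, `total_debt`, `cash`) and the helpers `pct` and `derive_metrics` are hypothetical.

```python
def pct(numerator, denominator):
    """Hypothetical helper: ratio as a percentage rounded to one decimal."""
    if numerator is None or not denominator:
        return None  # missing input or zero denominator: label the cell "N/A"
    return round(numerator / denominator * 100, 1)


def derive_metrics(years):
    """Four years in (oldest first), three display years out."""
    rows = []
    # Pair each year with the one before it; the earliest year is only a growth base.
    for prev, cur in zip(years, years[1:]):
        rows.append({
            "fy": cur["fy"],
            "revenue_growth_pct": pct(cur["revenue"] - prev["revenue"], prev["revenue"]),
            "gross_margin_pct": pct(cur.get("gross_profit"), cur["revenue"]),
            "ebitda_margin_pct": pct(cur.get("ebitda"), cur["revenue"]),
            "net_debt": cur["total_debt"] - cur["cash"],
        })
    return rows
```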

**Capital Structure (separate compact sub-table below the Financial Summary):**
Do NOT append these rows to the 3-year Financial Summary table — blank cells in prior-year columns look like missing data. Instead, render as a separate 2-column sub-table (Metric | Value) directly below, showing only the most recent fiscal year:

| Metric | FY[latest] |
|---|---|
| Total Debt | $XXM |
| Cash & Equivalents | $XXM |
| Net Debt | $XXM |

This matches the capital structure format used in Corp Dev and IB/M&A tear sheets. Keep it tight — no extra spacing between the Financial Summary and this sub-table.
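
The sub-table rows follow from net debt being total debt minus cash and equivalents. This is a small sketch, assuming inputs in $M; `capital_structure`, `fmt_millions`, and showing a net cash position in parentheses are assumptions.

```python
def fmt_millions(value):
    """Hypothetical formatter; assumption: negatives (net cash) appear in parentheses."""
    text = f"${abs(value):,.0f}M"
    return f"({text})" if value < 0 else text


def capital_structure(total_debt, cash):
    """Hypothetical helper: (Metric, Value) rows for the latest fiscal year only."""
    return [
        ("Total Debt", fmt_millions(total_debt)),
        ("Cash & Equivalents", fmt_millions(cash)),
        ("Net Debt", fmt_millions(total_debt - cash)),
    ]
```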

### 6. Revenue & Segment Breakdown
If segment data is available from the tools, include a compact segment revenue table. This is essential context for equity research — analysts need to see which business lines are driving growth.

| Segment | Revenue ($M) | % of Total | YoY Growth |
|---|---|---|---|
| [Segment A] | | | |
| [Segment B] | | | |

Keep this compact for the one-pager: table only, no qualitative paragraph. If segment data is unavailable, skip this section entirely — do not include a blank or placeholder table.
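
The table columns can be derived from the two fiscal years pulled in Query 2b. This is a minimal sketch, assuming `current` and `prior` map segment names to revenue in $M; `segment_table` is hypothetical, and consolidated total revenue is the denominator for % of Total.

```python
def segment_table(current, prior, consolidated_revenue):
    """Hypothetical helper: rows of (segment, revenue, % of total, YoY %), or None."""
    if not current:
        return None  # no segment data: skip the section entirely
    total = consolidated_revenue  # denominator is consolidated total revenue
    rows = []
    for name, revenue in current.items():
        share = round(revenue / total * 100, 1) if total else None
        base = prior.get(name)
        # A segment with no prior-year figure gets no growth value.
        growth = round((revenue / base - 1) * 100, 1) if base else None
        rows.append((name, revenue, share, growth))
    return rows
```

The segment sum may differ from consolidated revenue when a company reports intersegment eliminations, so use consolidated revenue as the denominator.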

### 7. Recent Earnings Highlights
Include the quarter and date (e.g., "Q3 FY2025, October 2025"). Write 3-4 bullets with an **investment lens**: this audience wants segment-level specifics, not strategic themes.

**Lead with guidance if provided.** If management issued forward guidance, make it the first bullet with a bold **Guidance:** prefix (e.g., "**Guidance:** FY2026 EPS of $19.40–$19.65, implying 9–10% growth; organic revenue growth of 6–8%."). Guidance is the single most actionable forward-looking data point for an analyst — do not bury it among operating highlights.

**Beat/miss context (data permitting):** If consensus estimate data is available for the reported period, frame the headline result bullet as a beat/miss: "Revenue of $X beat/missed consensus of $Y by Z%." If consensus data for the reported period is not available from the tools, describe results in absolute terms and growth rates only — do not fabricate consensus figures.

Use the remaining bullets to cover:
- Segment-level performance: which business lines accelerated or decelerated
- Margin trajectory: any commentary on cost structure or profitability trends

Attribute to management: "Management highlighted…" or "CFO noted…" rather than declarative claims. This section should feel like an earnings recap, not a press release summary.
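
The bullet ordering and beat/miss framing can be sketched as follows. This is a minimal sketch, assuming revenue figures in $M; `headline_bullet` and `earnings_bullets` are hypothetical names, and the "in line" wording for a surprise that rounds to 0.0% is an assumption.

```python
def headline_bullet(actual, consensus=None, prior=None):
    """Hypothetical helper: beat/miss if consensus exists, else absolute terms and growth."""
    text = f"Revenue of ${actual:,.0f}M"
    if consensus:
        surprise = (actual / consensus - 1) * 100
        if round(surprise, 1) == 0:  # assumption: treat as in line
            return f"{text} was in line with consensus of ${consensus:,.0f}M."
        verb = "beat" if surprise > 0 else "missed"
        return f"{text} {verb} consensus of ${consensus:,.0f}M by {abs(surprise):.1f}%."
    if prior:
        growth = (actual / prior - 1) * 100
        direction = "up" if growth >= 0 else "down"
        return f"{text}, {direction} {abs(growth):.1f}% YoY."
    return f"{text}."


def earnings_bullets(guidance, headline, others):
    """Hypothetical helper: guidance first when present, capped at four bullets."""
    bullets = [f"**Guidance:** {guidance}"] if guidance else []
    return (bullets + [headline] + list(others))[:4]
```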

### 8. Key Operating Metrics
2-3 sector-relevant KPIs if available from the data (subscriber count, same-store sales, NIM, etc.). If nothing sector-specific, compute ROE and ROIC from the financials already retrieved. Optional — drop if space is tight.
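
ROE and ROIC have several common definitions, and this file does not fix one. The sketch below assumes ROE is net income over average equity, and ROIC is after-tax operating income (NOPAT) over debt plus equity minus cash. The function names are hypothetical, and equity, EBIT, and the tax rate are inputs Query 2 does not request.

```python
def roe_pct(net_income, equity_begin, equity_end):
    """Assumed definition: net income / average shareholders' equity."""
    avg_equity = (equity_begin + equity_end) / 2
    if avg_equity <= 0:
        return None  # not meaningful with zero or negative equity
    return round(net_income / avg_equity * 100, 1)


def roic_pct(ebit, tax_rate, total_debt, equity, cash):
    """Assumed definition: NOPAT / (debt + equity - cash); tax_rate is a fraction."""
    invested_capital = total_debt + equity - cash
    if invested_capital <= 0:
        return None
    nopat = ebit * (1 - tax_rate)
    return round(nopat / invested_capital * 100, 1)
```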

### 9. Stock Performance (cut first)
Period return table. Low analytical value for this audience — cut this before anything else.

| Period | Return |
|---|---|
| 1 Month | |
| 3 Month | |
| YTD | |
| 1 Year | |

## Formatting Notes
- **This is the densest tear sheet type.** It should feel noticeably more compressed than the other templates.
- Financial Summary table: 8pt text (size: 16, in half-points), row height 240 DXA (12pt). Tightest spacing of any template.
- Valuation Snapshot and Consensus Estimates: 8.5pt text (size: 17), placed at the visual center of the page because analysts scan these first.
- Body text: 8.5pt (size: 17), smaller than the global 9pt default. Every half-point matters on a one-pager.
- Section spacing: minimize. 6pt before section headers (not the global 12pt), 2pt after rules.
- Bold any metric showing a notable inflection (growth turning positive, margin expansion/compression).
- Prioritize information over whitespace at every turn.
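
The unit conversions and the bolding rule above can be sketched together. This is a minimal sketch, assuming Word's conventions of font sizes in half-points and DXA as twentieths of a point; the helper names are hypothetical, and the caller supplies the threshold for a "notable" margin move.

```python
def half_points(pt):
    """Hypothetical helper: font size in points to half-points (8pt -> 16)."""
    return round(pt * 2)


def dxa(pt):
    """Hypothetical helper: points to DXA, at 20 DXA per point (12pt -> 240)."""
    return round(pt * 20)


def is_inflection(kind, prev, cur, margin_threshold):
    """Hypothetical helper: decide whether to bold a metric; values are percentages."""
    if prev is None or cur is None:
        return False
    if kind == "growth":
        return prev <= 0 < cur  # growth turning positive
    if kind == "margin":
        # Expansion or compression of at least the caller's threshold, in points.
        return abs(cur - prev) >= margin_threshold
    return False
```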
