# Investment Banking / M&A Tear Sheet

## Purpose
A company profile for transaction context — potential target, acquirer, or pitchbook inclusion. Emphasis on strategic positioning, segment detail, business relationships, and M&A activity. Valuation framed in transaction multiples, not investment thesis.

**Default page length:** 1-2 pages. IB company profiles routinely spill to a second page, especially when segment and M&A data is rich.

## Query Plan

Start with these queries. If a query returns incomplete results, split it into narrower queries and follow up.

**Query 1 — Profile + identification:**
"[Company] business description headquarters founded employees sector industry ownership structure major shareholders"
→ Header, Business Overview
→ **Immediately write** to `/tmp/tear-sheet/company-profile.txt`

**Query 2 — Segments + financials:**
"[Company] revenue by segment business unit last 2 fiscal years AND annual income statement revenue gross profit EBITDA operating income net income capex free cash flow total debt cash and equivalents last 4 fiscal years"
→ Segment Breakdown (need 2 years to compute YoY growth), Financial Summary (pull 4 years; display 3; use the earliest year only for YoY growth computation)
→ **Immediately write** raw financials to `/tmp/tear-sheet/financials.csv`
→ **Immediately write** segment data to `/tmp/tear-sheet/segments.csv` (skip if no segment data returned)
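
The "write immediately, skip if empty" pattern could look like this minimal sketch. The helper name `write_csv` and the sample figures are assumptions for illustration; the directory and file names come from the query plan, and the column names come from the file schemas in the skill's `SKILL.md`.

```python
import csv
import tempfile
from pathlib import Path

WORK_DIR = Path("/tmp/tear-sheet")


def write_csv(name, rows, work_dir=WORK_DIR):
    """Hypothetical helper: write a list of dicts to CSV; return the path, or None if empty."""
    if not rows:
        return None  # nothing returned by the tool, so no file is created
    work_dir = Path(work_dir)
    work_dir.mkdir(parents=True, exist_ok=True)
    path = work_dir / name
    with path.open("w", newline="", encoding="utf-8") as f:
        # Column order follows the keys of the first row.
        writer = csv.DictWriter(f, fieldnames=list(rows[0]))
        writer.writeheader()
        writer.writerows(rows)
    return path


# Usage with the financials.csv columns and made-up figures, in a throwaway directory.
with tempfile.TemporaryDirectory() as demo_dir:
    write_csv("financials.csv", [{"period": "FY2021", "line_item": "revenue", "value": 100.0, "source": "sample"}], demo_dir)
    write_csv("segments.csv", [], demo_dir)  # skipped: no segment data
```

Returning `None` instead of writing a header-only file makes a missing `segments.csv` an unambiguous signal that no segment data came back.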

**Query 3 — Valuation + comps:**
If the user provided specific comparable companies, query each:
"[Comp company] enterprise value EV/Revenue EV/EBITDA revenue growth EBITDA margin"
Otherwise:
Use the competitors tool to identify 3-5 public peers, then pull EV/Revenue (NTM), EV/EBITDA (NTM), revenue growth %, and EBITDA margin % for each.
Also: "[Company] enterprise value market capitalization EV/Revenue EV/EBITDA valuation multiples"
→ Header (EV/market cap), Trading Comps
→ **Immediately write** company multiples to `/tmp/tear-sheet/valuation.csv`
→ **Immediately write** peer data to `/tmp/tear-sheet/peer-comps.csv`
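
The branch between user-supplied comps and discovered peers can be sketched as follows. `valuation_queries` and the `find_peers` callback (a stand-in for the competitors tool) are hypothetical, and the query wording for discovered peers is an assumption; the other two query strings are taken from Query 3.

```python
def valuation_queries(company, user_comps, find_peers):
    """Hypothetical helper: return the list of query strings for Query 3."""
    if user_comps:
        # User-provided comps are queried as given.
        template = "{} enterprise value EV/Revenue EV/EBITDA revenue growth EBITDA margin"
        peers = list(user_comps)
    else:
        # Assumed wording for the NTM pull; keep at most 5 discovered peers.
        template = "{} EV/Revenue NTM EV/EBITDA NTM revenue growth EBITDA margin"
        peers = list(find_peers(company))[:5]
    queries = [template.format(peer) for peer in peers]
    # The company's own valuation query runs in both branches.
    queries.append(
        f"{company} enterprise value market capitalization "
        "EV/Revenue EV/EBITDA valuation multiples"
    )
    return queries


# Usage with placeholder names; the lambda stands in for the competitors tool.
queries = valuation_queries("ExampleCo", [], lambda c: ["Peer A", "Peer B", "Peer C"])
```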

**Query 4 — M&A activity:**
"[Company] acquisitions divestitures completed transactions last 5 years deal value"
→ Company's own deals
→ **Immediately write** to `/tmp/tear-sheet/ma-activity.csv`

**Query 5 — Comparable transactions (data permitting):**
Use the specific industry from the Query 1 results (e.g., "cloud observability software M&A transactions", not "technology M&A"). If the user specified comps, also try: "[Comp company] acquisition deal multiples"
→ Comparable Transactions
→ **Append** comparable transactions to `/tmp/tear-sheet/ma-activity.csv` (add `type=precedent` to distinguish them from the company's own deals)
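
One way to append precedents without overwriting the company's own deals is sketched here. `append_precedents` and the sample row are assumptions; the columns are the `ma-activity.csv` schema from the tear-sheet SKILL.md, for the file that Query 4 writes.

```python
import csv
import tempfile
from pathlib import Path

# Schema for ma-activity.csv from the tear-sheet SKILL.md.
FIELDS = ["date", "target", "deal_value", "type", "rationale", "source"]


def append_precedents(path, deals):
    """Hypothetical helper: append deals to the CSV, tagging each as a precedent."""
    path = Path(path)
    # Write the header only if the file is missing or empty.
    needs_header = not path.exists() or path.stat().st_size == 0
    with path.open("a", newline="", encoding="utf-8") as f:
        writer = csv.DictWriter(f, fieldnames=FIELDS, restval="")  # missing fields stay blank
        if needs_header:
            writer.writeheader()
        for deal in deals:
            writer.writerow({**deal, "type": "precedent"})


# Usage with a made-up deal, in a throwaway directory.
with tempfile.TemporaryDirectory() as demo_dir:
    append_precedents(
        Path(demo_dir) / "ma-activity.csv",
        [{"date": "2023-05", "target": "Target X"}],
    )
```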

**Query 6 — Relationships + ownership:**
"[Company] key customers suppliers partners business relationships institutional ownership insider ownership"
→ Business Relationships, Ownership (data permitting)
→ **Immediately write** to `/tmp/tear-sheet/relationships.txt`

## Sections

Listed in priority order. See "Page Budget & Cut Order" below for explicit cut guidance.

### 1. Company Header
Key-value block with transaction-relevant identifiers.

| Field | Notes |
|---|---|
| Company name | Large, bold |
| Ticker & Exchange | If public; omit for private |
| HQ Location | City, State/Country |
| Founded | Year |
| Employees | Approximate headcount |
| Market Cap / Valuation | Market cap if public; latest known valuation if private |
| Enterprise Value | |
| Ownership | Public / PE-backed (name sponsor) / Family / Other |

For private companies: display "Private Company" prominently and omit the ticker and exchange.

### 2. Business Overview
**This is a pitchbook paragraph, not a CIQ summary.** Do not paste the company description from the data tools. Rewrite in 4-6 sentences using pitchbook prose:
- Characterize the revenue model (recurring vs. transactional, subscription vs. license)
- Name the customer base at scale ("serves 80% of Fortune 500 banks")
- Identify competitive moats by name ("proprietary dataset of X", "only provider with Y")
- Frame growth vectors that would matter to a buyer or seller

The tone should be confident and specific. A banker reading this paragraph should immediately understand the company's strategic positioning.

### 3. Revenue & Segment Breakdown
Revenue by business unit or product line.

| Segment | Revenue ($M) | % of Total | YoY Growth |
|---|---|---|---|
| [Segment A] | | | |
| [Segment B] | | | |
| **Total** | | **100%** | |

**If segment data isn't available:** Replace the table with 2-3 sentences describing the revenue mix qualitatively (e.g., "Revenue is primarily derived from subscription licenses (~70%) and professional services (~30%)."). A blank table looks broken — a qualitative description still conveys useful information.
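
A minimal sketch of the arithmetic behind the segment table, taking segment revenue as two `{segment: $M}` dicts plus consolidated total revenue for each year, which is the denominator for % of total. `segment_rows`, the one-decimal rounding, and the sample figures are illustrative assumptions.

```python
def segment_rows(current, prior, total, prior_total):
    """Hypothetical helper: return (segment, revenue, % of total, YoY %) rows, or None."""
    if not current:
        return None  # caller falls back to the qualitative description

    def yoy(now, before):
        # No prior-year figure (e.g., a new segment) means growth is undefined.
        return round((now / before - 1) * 100, 1) if before else None

    rows = [
        (name, revenue, round(revenue / total * 100, 1), yoy(revenue, prior.get(name)))
        for name, revenue in current.items()
    ]
    rows.append(("Total", total, 100.0, yoy(total, prior_total)))
    return rows


# Usage with made-up figures.
rows = segment_rows({"Segment A": 300, "Segment B": 100}, {"Segment A": 250, "Segment B": 100}, 400, 350)
# [('Segment A', 300, 75.0, 20.0), ('Segment B', 100, 25.0, 0.0), ('Total', 400, 100.0, 14.3)]
```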

### 4. Financial Summary (3-Year + LTM)
Actual fiscal years as column headers. **If LTM (last twelve months) data is available, add an LTM column to the right of the most recent fiscal year.** Label it "LTM [quarter end date]" (e.g., "LTM Q3 2025"). Bankers work off LTM for valuation cross-checks — a fiscal-year-only view can be 6+ months stale.

| Metric ($M) | FY20XX | FY20XX | FY20XX | LTM [date] |
|---|---|---|---|---|
| Revenue | | | | |
| Revenue Growth % | | | | |
| Gross Profit | | | | |
| Gross Margin % | | | | |
| EBITDA | | | | |
| EBITDA Margin % | | | | |
| Operating Income | | | | |
| Net Income | | | | |
| Capex | | | | |
| Free Cash Flow | | | | |
| FCF Margin % | | | | |

In M&A context, margins and FCF conversion matter as much as absolute scale — a buyer is evaluating efficiency and cash generation potential.
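
The percentage rows and an LTM cross-check can be sketched as below. `derived_metrics`, `ltm`, the dict keys, and all figures are assumptions. The LTM function uses the common roll-forward (last fiscal year plus current year-to-date minus prior year-to-date), which assumes interim figures are available.

```python
def derived_metrics(years):
    """Hypothetical helper: growth and margin rows for the last 3 of 4 fiscal years."""
    ordered = sorted(years, key=lambda y: y["fiscal_year"])
    out = []
    # Pairing each year with its predecessor uses the earliest year only as a growth base.
    for prev, cur in zip(ordered, ordered[1:]):
        revenue = cur["revenue"]
        out.append({
            "fiscal_year": cur["fiscal_year"],
            "revenue_growth_pct": round((revenue / prev["revenue"] - 1) * 100, 1),
            "gross_margin_pct": round(cur["gross_profit"] / revenue * 100, 1),
            "ebitda_margin_pct": round(cur["ebitda"] / revenue * 100, 1),
            "fcf_margin_pct": round(cur["fcf"] / revenue * 100, 1),
        })
    return out[-3:]


def ltm(last_fy, ytd_current, ytd_prior):
    """Roll a flow item (revenue, EBITDA, FCF) forward to the last twelve months."""
    return last_fy + ytd_current - ytd_prior


# Usage with made-up figures in $M.
years = [
    {"fiscal_year": 2021, "revenue": 400, "gross_profit": 220, "ebitda": 60, "fcf": 30},
    {"fiscal_year": 2022, "revenue": 500, "gross_profit": 280, "ebitda": 90, "fcf": 40},
    {"fiscal_year": 2023, "revenue": 600, "gross_profit": 348, "ebitda": 114, "fcf": 54},
    {"fiscal_year": 2024, "revenue": 750, "gross_profit": 450, "ebitda": 150, "fcf": 75},
]
metrics = derived_metrics(years)
ltm_revenue = ltm(750, 620, 540)  # 830
```

LTM margins should be recomputed from the LTM dollar figures; the roll-forward applies to flows, not to ratios.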

**Capital Structure** (compact sub-table below the financial summary):

| Metric | Value |
|---|---|
| Total Debt | $XXM |
| Cash & Equivalents | $XXM |
| Net Debt | $XXM |
| Net Debt / EBITDA | X.Xx |
| S&P Credit Rating | XX (if available) |

Pull debt and cash from the balance sheet data already retrieved in Query 2. This block is standard in any banker's company profile: total debt, leverage ratio, and credit rating tell a buyer what the financing picture looks like. If the credit rating is unavailable, omit that row.
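
A short sketch of how the sub-table might be assembled. `capital_structure` and the sample figures are hypothetical, and two display choices are assumptions: "NM" (not meaningful) for non-positive EBITDA, and parentheses for a net cash position.

```python
def money(value_m):
    """Format $M; assumed convention: negatives in parentheses."""
    return f"(${-value_m:,.0f}M)" if value_m < 0 else f"${value_m:,.0f}M"


def capital_structure(total_debt, cash, ebitda, rating=None):
    """Hypothetical helper: return (metric, value) rows for the sub-table."""
    net_debt = total_debt - cash
    # Assumption: leverage is shown as "NM" when EBITDA is zero or negative.
    leverage = f"{net_debt / ebitda:.1f}x" if ebitda > 0 else "NM"
    rows = [
        ("Total Debt", money(total_debt)),
        ("Cash & Equivalents", money(cash)),
        ("Net Debt", money(net_debt)),
        ("Net Debt / EBITDA", leverage),
    ]
    if rating:  # omit the row when no rating is available
        rows.append(("S&P Credit Rating", rating))
    return rows


# Usage with made-up figures: net debt of $900M on EBITDA of $360M is 2.5x.
rows = capital_structure(total_debt=1200, cash=300, ebitda=360)
```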

### 5. Trading Comps
Company multiples **and operating metrics** — bankers use these together, not multiples in isolation.

**Forward multiples are mandatory when available.** The table must include NTM multiples if the tools return them. Showing only trailing multiples when forward data exists is a significant gap — bankers price deals on forward earnings.

**Peer columns are expected.** If the user provided comps, each gets its own column. If not, use the competitors tool to identify 3-5 public peers, pull their multiples and operating metrics, and include them. A company-only trading comps table without peer context is incomplete for any banking use case.

| Metric | [Company] | [Comp 1] | [Comp 2] | [Comp 3] | Peer Median |
|---|---|---|---|---|---|
| EV/Revenue (NTM) | | | | | |
| EV/EBITDA (NTM) | | | | | |
| Revenue Growth % | | | | | |
| EBITDA Margin % | | | | | |

If only the company's own multiples are available after attempting peer queries, show those and list selected peer names below the table.

For private companies, skip this section.
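
The Peer Median column could be computed as in this sketch, assuming each peer is a dict of metrics with `None` for values the tools did not return. `peer_medians`, the metric keys, and the figures are illustrative; excluding the subject company from the median is also an assumption.

```python
from statistics import median

# Assumed keys, one per row of the comps table.
METRICS = ["ev_revenue_ntm", "ev_ebitda_ntm", "revenue_growth_pct", "ebitda_margin_pct"]


def peer_medians(peers):
    """Hypothetical helper: median of each metric across peers (subject company not included)."""
    result = {}
    for metric in METRICS:
        # Skip missing values rather than treating them as zero.
        values = [p[metric] for p in peers.values() if p.get(metric) is not None]
        result[metric] = round(median(values), 1) if values else None
    return result


# Usage with made-up figures.
medians = peer_medians({
    "Comp 1": {"ev_revenue_ntm": 4.0, "ev_ebitda_ntm": 12.0},
    "Comp 2": {"ev_revenue_ntm": 6.0, "ev_ebitda_ntm": None},
    "Comp 3": {"ev_revenue_ntm": 9.0, "ev_ebitda_ntm": 18.0},
})
```

With only 3-5 peers, a single outlier multiple moves a mean far more than a median.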

### 6. M&A Activity
Two parts. **Deal values are expected in this section** — bankers notice when they're missing.

**Hard rule: If the M&A tools return a transaction value, it must appear in the output.** Never downgrade a known deal value to "Undisclosed" — this is a data integrity violation. Use "Undisclosed" only when the tools genuinely return no value for a transaction.

**a) Company's Own Transactions:**

**The table must include a dedicated Deal Value column.** Do not merge deal values into a Notes or Rationale column — bankers scan for numbers, and a dedicated column enables that.

| Date | Target / Divested | Deal Value ($M) | Type | Rationale |
|---|---|---|---|---|
| | | | Acquisition / Divestiture | |

If none found: "No disclosed transactions in the last 5 years."
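
The deal-value rule and the empty-table fallback might be enforced as follows. The function names, dict keys, and sample deals are assumptions, as is representing "no value returned" with `None` or a missing key.

```python
def deal_value_cell(value_m):
    """Show any returned value; use "Undisclosed" only when the tool returned none."""
    return "Undisclosed" if value_m is None else f"{value_m:,.1f}"


def own_deals_table(deals):
    """Hypothetical helper: render section 6a as a markdown table."""
    if not deals:
        return "No disclosed transactions in the last 5 years."
    lines = [
        "| Date | Target / Divested | Deal Value ($M) | Type | Rationale |",
        "|---|---|---|---|---|",
    ]
    for d in deals:
        # The value gets its own column and is never folded into the rationale.
        cells = [d["date"], d["target"], deal_value_cell(d.get("value_m")), d["type"], d["rationale"]]
        lines.append("| " + " | ".join(cells) + " |")
    return "\n".join(lines)


# Usage with made-up deals.
table = own_deals_table([
    {"date": "2023-03", "target": "Target X", "value_m": 1250,
     "type": "Acquisition", "rationale": "New product line"},
    {"date": "2022-09", "target": "Unit Y",
     "type": "Divestiture", "rationale": "Non-core"},
])
```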

**b) Comparable Sector Transactions (data permitting):**
Use the specific industry identified earlier (e.g., "cloud infrastructure software M&A" not "technology M&A"). If the user specified comps, also look for transactions involving those specific companies.

| Date | Target | Acquirer | EV ($M) | EV/Rev | EV/EBITDA |
|---|---|---|---|---|---|

If not available from the tools: "Comparable transaction data not available from data source." Do not fabricate precedent multiples.

### 7. Key Business Relationships
Leverages S&P Capital IQ relationship data. Group by type:

- **Customers:** Top 3-5 named clients
- **Suppliers:** Key vendors and technology providers
- **Partners:** Strategic alliances, distribution, JVs
- **Competitors:** Key competitive names

For each entry, include the relationship type and a parenthetical descriptor explaining the nature of the relationship (e.g., "AWS — cloud infrastructure (primary hosting provider)", "JPMorgan — customer (enterprise analytics platform)"). A name alone without context isn't useful. Give this section breathing room — it's strategically valuable and most competing tear sheets lack it.

### 8. Ownership Snapshot (data permitting — omit if tools return nothing)
If the tools return institutional ownership, insider ownership percentage, or top holders, include a compact block:

- Top institutional holders (if available): list top 3-5 by ownership %.
- Insider ownership: aggregate percentage.

For PE-backed companies, name the sponsor, acquisition year, and ownership stake. Ownership structure directly affects deal complexity — a widely held public company, a founder-controlled company, and a PE-backed company each require fundamentally different deal approaches.

If ownership data is not returned by the tools, omit this section entirely rather than showing placeholders.
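
A sketch of the "include what exists, otherwise omit" logic. `ownership_block`, its parameters, the line wording, and the sample holders are assumptions.

```python
def ownership_block(holders=None, insider_pct=None, sponsor=None):
    """Hypothetical helper: return display lines, or None to omit the section.

    Assumed inputs: holders is {name: ownership %}; sponsor is (name, year, stake %).
    """
    lines = []
    if holders:
        # Rank by ownership percentage and keep at most 5 holders.
        top = sorted(holders.items(), key=lambda kv: kv[1], reverse=True)[:5]
        lines.append("Top institutional holders: " + ", ".join(f"{n} ({p:.1f}%)" for n, p in top))
    if insider_pct is not None:
        lines.append(f"Insider ownership: {insider_pct:.1f}%")
    if sponsor:
        name, year, stake = sponsor
        lines.append(f"Sponsor: {name} (acquired {year}, {stake:.1f}% stake)")
    return lines or None  # None means no placeholders and no section


# Usage with made-up holders.
block = ownership_block({"Fund A": 6.0, "Fund B": 9.5, "Fund C": 4.2}, insider_pct=3.0)
```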

**Do not include a Management Team table.** No S&P Global tool returns executive data — see Data Integrity Rule 10. Management names from training data will be stale.

## Page Budget & Cut Order

**Target: 2 pages maximum.** IB profiles can use both pages fully, but must not spill to a third. If content exceeds 2 pages, cut in this order (apply each step fully before moving to the next):

1. Ownership Snapshot (section 8): omit entirely
2. Comparable Sector Transactions (section 6b): keep the company's own M&A, cut precedents
3. Business Relationships (section 7): compress to the top 3 competitors plus the top 2 each of suppliers, partners, and customers; shorten each entry's description to the parenthetical only
4. Capital Structure (section 4): merge Net Debt / EBITDA into the Financial Summary as a single row
5. Trading Comps (section 5): reduce to 3 peers

Never cut: Business Overview (2), Revenue & Segment Breakdown (3), Financial Summary (4 core), M&A Activity company transactions (6a).
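
The cut order can be sketched as an ordered list of steps that stops as soon as the sheet fits. The dict layout, the step names, and the `estimate_pages` callback are hypothetical, and descriptor shortening in step 3 is left out for brevity.

```python
import copy

MAX_PAGES = 2


def drop_ownership(sheet):
    sheet.pop("ownership", None)


def drop_precedents(sheet):
    sheet.pop("precedents", None)  # the company's own deals are untouched


def compress_relationships(sheet):
    limits = {"competitors": 3, "suppliers": 2, "partners": 2, "customers": 2}
    groups = sheet.get("relationships", {})
    for group, limit in limits.items():
        if group in groups:
            groups[group] = groups[group][:limit]


def merge_capital_structure(sheet):
    cap = sheet.pop("capital_structure", {})
    if "Net Debt / EBITDA" in cap:  # keep leverage as one Financial Summary row
        sheet["financial_summary"]["Net Debt / EBITDA"] = cap["Net Debt / EBITDA"]


def trim_peers(sheet):
    if "peers" in sheet:
        sheet["peers"] = sheet["peers"][:3]


# Protected sections (2, 3, 4 core, 6a) have no step that removes them.
CUT_ORDER = [drop_ownership, drop_precedents, compress_relationships,
             merge_capital_structure, trim_peers]


def fit_to_budget(sheet, estimate_pages):
    """Hypothetical helper: apply cuts in order until the estimate fits the budget."""
    sheet = copy.deepcopy(sheet)  # leave the caller's data intact
    applied = []
    for step in CUT_ORDER:
        if estimate_pages(sheet) <= MAX_PAGES:
            break
        step(sheet)
        applied.append(step.__name__)
    return sheet, applied


# Usage with a toy estimator that fits once precedents are gone.
draft = {"financial_summary": {}, "ownership": ["..."], "precedents": ["..."]}
final, applied = fit_to_budget(draft, lambda s: 3 if "precedents" in s else 2)
# applied == ['drop_ownership', 'drop_precedents']
```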

## Formatting Notes
- Business Overview and Segment Breakdown get the most visual weight.
- **M&A Activity is the signature section:** Use Accent color (#2E75B6) fill with white bold text for M&A table headers — this is the only table that uses a different header color from the standard #D6E4F0. It should catch the eye on a scan.
- **Business Relationships: give breathing room when space permits.** Use 6pt spacing between relationship groups and full descriptors on each entry. If the content would spill onto page 3, compress per the cut order above; this section is high-value but also the most compressible.
- For private companies, the header, business overview, financials, and relationships form the core; other sections may be sparse.
- **Two-page discipline:** Before rendering, mentally estimate page count. If Business Relationships + M&A Activity together will exceed one full page, start cutting per the cut order.
