# Sales / Business Development Tear Sheet

## Purpose
A briefing document that prepares a sales or BD team for a client meeting. It emphasizes three things: the prospect's business, what leadership is publicly prioritizing, and the angles that connect your product or service to their needs. Financials are simplified to scale and trajectory.

This is the most narrative-driven tear sheet type. It should read like a briefing memo, not a data sheet.

**Default page length:** 1-2 pages. There is no strict convention; prioritize readability over compression.

## Query Plan

Start with these queries. Follow up if results are incomplete.

**Query 1 — Company profile + financials:**
"[Company] business description overview products services headquarters employees sector industry revenue gross margin last 2 fiscal years"
→ Header, Company Overview, Financial Snapshot
→ **Immediately write** to `/tmp/tear-sheet/company-profile.txt`
→ **Immediately write** raw financials to `/tmp/tear-sheet/financials.csv`

**Query 2 — Strategy + earnings:**
"[Company] most recent earnings call strategic priorities CEO commentary guidance key initiatives"
→ Strategic Priorities, Header (guidance and EPS fields)
→ **Immediately write** to `/tmp/tear-sheet/earnings.txt`

**Query 3 — Relationships + news:**
"[Company] key customers suppliers partners competitors business relationships recent acquisitions partnerships announcements"
→ Key Relationships, Recent News
→ **Immediately write** to `/tmp/tear-sheet/relationships.txt`

Three queries are usually sufficient. For well-known companies, they return rich results. For smaller or private companies, Queries 2 and 3 may be sparse, which is fine: the qualitative sections still deliver value because Claude synthesizes whatever is available into useful framing.
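
The "immediately write" steps in the query plan can be sketched as one small helper. The directory and file names come from the plan; the `save_result` function and the `OUTPUT_FILES` keys are hypothetical. The text passed in must already follow the file's schema from the skill's `SKILL.md`, such as key-value text for `company-profile.txt` and CSV with the columns `period,line_item,value,source` for `financials.csv`.

```python
from pathlib import Path

WORK_DIR = Path("/tmp/tear-sheet")

# Hypothetical labels mapped to the file names in the query plan.
OUTPUT_FILES = {
    "profile": "company-profile.txt",      # Query 1
    "financials": "financials.csv",        # Query 1
    "earnings": "earnings.txt",            # Query 2
    "relationships": "relationships.txt",  # Query 3
}


def save_result(kind: str, text: str, work_dir: Path = WORK_DIR) -> Path:
    """Hypothetical helper: write data already in the file's schema, return its path."""
    path = work_dir / OUTPUT_FILES[kind]  # KeyError on an unknown label
    work_dir.mkdir(parents=True, exist_ok=True)
    path.write_text(text, encoding="utf-8")  # overwrites any earlier result
    return path
```

Calling it right after each query, before any synthesis, leaves the retrieved data on disk so that later sections can read it back.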

## Sections

Listed in priority order. Cut from the bottom if space is constrained.

### 1. Company Header
Streamlined — identification only, no valuation metrics.

| Field | Notes |
|---|---|
| Company name | Large, bold |
| Ticker & Exchange | If public; omit for private |
| HQ | City, State/Country |
| Industry / Sector | |
| Employees | |
| Annual Revenue (latest) | Round to nearest $B or $M |
| Market Cap | If public; omit for private |
| FY Revenue Guidance | If available from earnings data; e.g., "6–8% organic growth" |
| FY EPS or EPS Guidance | If public company; pull from `earnings.txt` |
| Key Financial Metric | Adj. EPS, EBITDA margin, or similar — one headline number |

Forward guidance and EPS data come from Query 2 (earnings), so read `earnings.txt` as well as `company-profile.txt` when populating the header.

One horizontal band at the top. No enterprise value, no beta — this audience doesn't need them.
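
A minimal sketch of two header rules from the field table: rounding revenue to the nearest $B or $M, and omitting public-only fields for private companies. The names `format_revenue` and `build_header` are hypothetical. It assumes revenue is in US dollars and that the unit switches to billions once the value rounds to $1,000M. Fields with no data show as "N/A".

```python
# Fields the header table marks as applying to public companies only.
PUBLIC_ONLY = {"Ticker & Exchange", "Market Cap", "FY EPS or EPS Guidance"}


def format_revenue(usd: float) -> str:
    """Hypothetical helper: round to the nearest $B or $M."""
    millions = round(usd / 1e6)
    if millions >= 1000:  # assumed cutoff between $M and $B
        return f"${round(usd / 1e9):,}B"
    return f"${millions:,}M"


def build_header(fields: dict, is_public: bool) -> dict:
    """Hypothetical helper: mark missing fields N/A, hide public-only ones if private."""
    return {
        name: "N/A" if value is None else value
        for name, value in fields.items()
        if is_public or name not in PUBLIC_ONLY
    }
```

Checking the rounded millions first means a value just under one billion displays as `$1B` rather than `$1,000M`.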

### 2. Company Overview
The most important section. A sales rep should read this and walk into a meeting with a solid grasp of the prospect.

**Do not paste the CIQ company summary.** It reads like an SEC filing and will lose a non-finance audience. Rewrite in 3-5 sentences of plain language:
- What the company does (no investor jargon — say "sells" not "monetizes", say "yearly revenue" not "top-line CAGR")
- Who their customers are
- How they make money
- Where they operate
- What makes them distinctive

Write in prose paragraphs. A non-finance person should understand every sentence.
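
The length and jargon rules for the overview can be partly checked by a rough lint, sketched here. The `check_overview` function is hypothetical, the jargon list holds only the two terms named in this section, and splitting sentences on end punctuation is an assumption that miscounts abbreviations such as "Inc."

```python
import re

# Only the terms named in this section; extend as needed.
JARGON = ("monetizes", "top-line CAGR")


def check_overview(text: str) -> list:
    """Hypothetical lint: return a list of problems (empty if none found)."""
    problems = []
    # Assumed heuristic: a sentence ends at ., ! or ? followed by whitespace.
    sentences = [s for s in re.split(r"(?<=[.!?])\s+", text.strip()) if s]
    if not 3 <= len(sentences) <= 5:
        problems.append(f"expected 3-5 sentences, found {len(sentences)}")
    lowered = text.lower()
    problems += [f"jargon: {term}" for term in JARGON if term.lower() in lowered]
    return problems
```

An empty result only means the draft cleared these two checks; it still needs a read-through for plain language.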

### 3. Strategic Priorities & Management Commentary
What is leadership focused on right now? If you know what the CEO is talking about, you can align your pitch.

**This is NOT an earnings recap.** Do not reuse the bullets from the equity research tear sheet. Extract 3-5 *strategic themes*, each with a short label and supporting data points. For example:

- **AI/Data Monetization:** Management is investing aggressively in AI capabilities, allocating $X to R&D in FY2024 and launching three new AI-powered products.
- **Margin Expansion:** CEO cited operational efficiency as a top priority, targeting 200bps of operating margin improvement through automation.
- **International Growth:** Opening new offices in EMEA; Europe now represents 25% of revenue, up from 18%.

Each bullet should answer: "What does this company care about right now, and what evidence supports it?" A sales rep should read these and immediately see angles to connect their product.

If earnings call data isn't available (common for private companies), replace with "Recent Developments" pulling from whatever news or announcements the tools return.

### 4. Financial Snapshot
A single compact table showing scale, direction, and one profitability signal. A sales rep needs to know three things: how big the company is, whether it is growing, and whether it is healthy.

| Metric | FY[prior year] | FY[latest] | YoY Change |
|---|---|---|---|
| Revenue | | | +X% |
| Gross Margin % | | | +X.Xpp |
| Employees | | | |

Three rows maximum. No EBITDA, no EV multiples, no balance sheet, no net income. Gross margin is the right single profitability metric for a sales audience: it's intuitive ("how much they keep after direct costs") and signals business health without requiring finance literacy. If the rep needs deeper financials, they can request the equity research version.

For private companies, this table may have only revenue and employees. Those two rows show scale and growth, which is enough for a sales meeting.
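
The YoY column mixes two units: revenue changes by a relative percentage (`+X%`), while gross margin changes by percentage points (`+X.Xpp`). A minimal sketch of both calculations follows; the function names and sample figures are hypothetical, and it assumes prior-year revenue is positive.

```python
def gross_margin_pct(revenue: float, direct_costs: float) -> float:
    """Share of revenue kept after direct costs, as a percentage."""
    return (revenue - direct_costs) / revenue * 100


def pct_change(prior: float, latest: float) -> str:
    """Relative change, formatted as +X% (assumes prior > 0)."""
    return f"{(latest - prior) / prior * 100:+.0f}%"


def pp_change(prior_pct: float, latest_pct: float) -> str:
    """Difference between two percentages, formatted as +X.Xpp."""
    return f"{latest_pct - prior_pct:+.1f}pp"


# Hypothetical figures in $M, not real company data.
revenue_yoy = pct_change(1000, 1100)  # "+10%"
margin_yoy = pp_change(
    gross_margin_pct(1000, 400),     # 60.0
    gross_margin_pct(1100, 412.5),   # 62.5
)  # "+2.5pp"
```

Running the margins through `pct_change` instead would report about +4%, which readers would likely misread as a four-point gain.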

### 5. Key Relationships & Ecosystem
Helps reps see who the prospect does business with and identify sales angles.

Four labeled lists, 3-5 names each with one-line descriptors:

**Customers:** Who they sell to. Helps the rep understand their go-to-market approach and spot shared target customers.
Example: "JPMorgan Chase — customer (enterprise analytics platform deployment)"

**Vendors / Technology:** What they buy. Identifies displacement or integration opportunities.
Example: "AWS — vendor (primary cloud infrastructure); Snowflake — vendor (data warehouse)"

**Partners:** Who they work with. Co-sell angles, mutual connections.
Example: "Deloitte — partner (implementation for enterprise clients)"

**Competitors:** Who they compete against. Positioning context.
Example: "Bloomberg — competitor (financial data terminal)"

Every entry needs a parenthetical descriptor so the rep understands *what* the relationship means, not just *who*.

If relationship data isn't available, note "Relationship data not available" and move on.
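
One way to apply the entry format, the five-name cap, and the fallback note is sketched here. The `format_relationships` function and its `(name, descriptor)` input are hypothetical, and skipping entries that lack a descriptor (rather than looking one up) is an assumption.

```python
def format_relationships(entries: list, role: str, limit: int = 5) -> list:
    """Hypothetical helper: render (name, descriptor) pairs for one list."""
    lines = [
        f"{name} \u2014 {role} ({descriptor.strip()})"  # same dash as the examples
        for name, descriptor in entries
        if descriptor.strip()  # assumption: drop entries with no descriptor
    ]
    # Fall back to the standard note when nothing usable remains.
    return lines[:limit] or ["Relationship data not available"]


vendors = format_relationships(
    [("AWS", "primary cloud infrastructure"), ("Snowflake", "data warehouse")],
    role="vendor",
)
```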

### 6. Recent News & Developments
3-5 one-sentence bullets, dated where possible. **Lead with the latest earnings report**: it's the most important recent event for a sales meeting and sets the context for everything else. Follow with M&A, product launches, leadership changes, and major wins, most recent first.

**Include upcoming catalysts at the end of the section** under a "**Coming Up:**" label. Examples: earnings dates, pending divestitures, product launches, investor days, regulatory milestones. These create natural openings for outreach and are often the best reason to contact the prospect ("I noticed you have your Investor Day coming up in Q2..."). Pull them from earnings call commentary and M&A data (pending transactions).
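
The ordering rules for this section (latest earnings first, remaining news newest first, catalysts split out for "Coming Up") can be sketched as follows. `NewsItem`, its fields, and `order_news` are hypothetical; placing undated items last and listing catalysts soonest first are assumptions.

```python
from dataclasses import dataclass
from datetime import date
from typing import Optional


@dataclass
class NewsItem:  # hypothetical record
    text: str
    when: Optional[date] = None
    is_earnings: bool = False
    upcoming: bool = False  # True for catalysts, which may have no date yet


def order_news(items: list, limit: int = 5) -> tuple:
    """Return (news bullets, Coming Up items)."""
    # Newest first; undated news sorts last (assumption).
    news = sorted((i for i in items if not i.upcoming),
                  key=lambda i: i.when or date.min, reverse=True)
    # The first earnings item in this order is the latest; move it to the front.
    earnings = next((i for i in news if i.is_earnings), None)
    if earnings is not None:
        news.remove(earnings)
        news.insert(0, earnings)
    # Soonest first; undated catalysts sort last (assumption).
    coming_up = sorted((i for i in items if i.upcoming),
                       key=lambda i: i.when or date.max)
    return news[:limit], coming_up
```

An explicit `upcoming` flag is used instead of comparing dates because a pending transaction may have no announced close date.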

### 7. Conversation Starters (cut first)
2-3 suggested talking points, framed as questions and synthesized from the data above. **Each starter must reference a specific strategic priority from Section 3**; generic questions are useless.

**Tag each starter with a suggested persona**, e.g., (CTO), (CFO), (CDO), (Head of Data), (VP Engineering), (Head of Procurement). A rep meeting a CTO needs a different opener than one meeting a CFO. If the user specified who they're meeting, generate starters for that persona only.

Examples:
- *(CTO/CDO)* "You mentioned [specific AI initiative from Section 3] on your last earnings call — how is that impacting your [relevant need]?"
- *(CFO/COO)* "With your [margin expansion target from Section 3], are you evaluating tools that could accelerate that timeline?"
- *(VP Strategy/Corp Dev)* "I noticed [Company] recently acquired [target] — does that change your approach to [capability]?"

If the user described what product/service they're selling, tailor these to connect the prospect's priorities to that offering. If not, keep them grounded in the prospect's strategic themes but generic in solution framing.
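
A minimal sketch of the persona tagging rule, assuming candidate starters have already been drafted. The `starters_for` function and the `personas` and `question` keys are hypothetical, and filtering a drafted pool stands in for generating starters for one persona only.

```python
from typing import Optional


def starters_for(drafts: list, persona: Optional[str] = None, limit: int = 3) -> list:
    """Hypothetical helper: filter by persona, then render in the example format."""
    if persona is not None:
        wanted = persona.lower()
        drafts = [d for d in drafts if wanted in {p.lower() for p in d["personas"]}]
    rendered = []
    for draft in drafts[:limit]:  # 2-3 starters at most
        tag = "/".join(draft["personas"])
        rendered.append(f'*({tag})* "{draft["question"]}"'.replace("\n", " ")
                        if False else "*(" + tag + ')* "' + draft["question"] + '"')
    return rendered
```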

**Validation test:** Before finalizing each conversation starter, verify it contains at least one specific number, date, product name, or initiative name drawn from the tear sheet. A question that could apply to any company in the sector is not a good conversation starter. "How are you thinking about AI?" is generic. "Your CEO mentioned $1B in AI investment since 2018 and 20% adoption of the iLEVEL auto-ingestion feature — how is that changing your analysts' workflows?" is specific and demonstrates preparation.
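
The validation test can be approximated by checking that a starter shares at least one figure or named item with the tear sheet text. This is a heuristic sketch: `is_specific`, the `names` list of product and initiative names, and the figure pattern are assumptions, and a shared small number can still produce a false pass.

```python
import re

# Assumed pattern: optional $, digits, optional unit (matches $1B, 2018, 20%, 200bps).
FIGURE = re.compile(r"\$?\d+(?:[.,]\d+)*(?:%|bps|pp|[BM]\b)?")


def is_specific(starter: str, tear_sheet: str, names: list) -> bool:
    """Hypothetical check: starter reuses a figure or name from the tear sheet."""
    if set(FIGURE.findall(starter)) & set(FIGURE.findall(tear_sheet)):
        return True
    starter_lc, sheet_lc = starter.lower(), tear_sheet.lower()
    # A name counts only if it appears in both the starter and the tear sheet.
    return any(n.lower() in starter_lc and n.lower() in sheet_lc for n in names)
```

Requiring the match on both sides also rejects a starter whose only specifics do not appear in the tear sheet.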

This section is Claude's synthesis, not raw data from the tools. Label it clearly as synthesis on the tear sheet.

## Formatting Notes
- **This should be the warmest, most readable tear sheet.** Keep the content rigorous, but make the formatting feel like a briefing memo, not a data terminal.
- Body text: use the full 9pt (size: 18, in half-points). Do not compress; favor readability over density.
- Line spacing: 1.15x on body paragraphs (slightly more generous than default). This template is the one where whitespace is a feature, not waste.
- Company Overview and Strategic Priorities should take ~40-50% of the page.
- Financial Snapshot: visually compact, secondary prominence. Keep it small and clean.
- Key Relationships: consider two-column layout (Customers + Vendors on left, Partners + Competitors on right) to save vertical space while keeping descriptors visible.
- Conversation Starters: use the indented block-style bullets. These are the payoff of the document — they should stand out visually.
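
Assuming the tear sheet is rendered to a Word (OOXML) document, where font size is stored in half-points and proportional line spacing in 240ths of a line, the body text settings convert as sketched here. The helper names and `BODY_STYLE` keys are hypothetical, not a library API.

```python
def half_points(points: float) -> int:
    """Font size in half-points (assumes OOXML w:sz units)."""
    return round(points * 2)


def line_240ths(multiple: float) -> int:
    """Line spacing in 240ths of a line (assumes w:lineRule="auto")."""
    return round(multiple * 240)


# Hypothetical style record for body paragraphs.
BODY_STYLE = {
    "size": half_points(9),     # 18
    "line": line_240ths(1.15),  # 276
}
```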
